What certifications has Anthropic obtained?

Updated yesterday

This article is about our commercial products, such as Claude for Work and the Anthropic API. For our consumer products, such as Claude Free, Pro, and Max (including when accounts on those plans use Claude Code), see here.

Anthropic is committed to the safety and security of our users' information and maintains the following compliance credentials:

  • HIPAA-ready configuration (Business Associate Agreement, or BAA, available)

  • ISO 27001:2022 (Information Security Management)

  • ISO/IEC 42001:2023 (AI Management Systems)

  • SOC 2 Type I & Type II

For more information and to request copies of our compliance documentation, please visit our Trust Portal.
