What is your approach to GDPR or related issues?

We approach data privacy and security holistically, assessing privacy laws and regulations worldwide alongside our customers’ needs in the unique context of artificial intelligence and large language models. Our Privacy Policy, Data Processing Addendum, and Help Center articles explain how Anthropic handles personal data, whether we receive it directly from consumers or act as a processor for our customers.
