What Cookies Does Anthropic Use?

The following tables provide brief descriptions of the cookies used on Anthropic websites.

These tables may be updated from time to time. See our Cookie Policy for more information on how and why we use cookies.

Necessary Cookies

Necessary cookies provide the basic functionality of our Services and cannot be refused. Examples include cookies used for authentication, site preferences (including your cookie opt-out preference), and security.

| Cookie Name | Purpose | Domain | First or Third Party | Lifespan |
| --- | --- | --- | --- | --- |
| sessionKey | Authentication | .anthropic.com, .claude.ai, console.anthropic.com | First | 1 month |
| sessionKeyV2 | Authentication | .anthropic.com, .claude.ai, console.anthropic.com | First | 1 hour |
| activitySessionId | Authentication | .anthropic.com, claude.ai, .console.anthropic.com | First | 12 hours |
| CH-prefers-color-scheme | Preferences | .anthropic.com, claude.ai, .console.anthropic.com | First | 1 year |
| lastActiveOrg | Preferences | .anthropic.com, claude.ai | First | 1 year |
| __ssid | Security | .anthropic.com, .claude.ai | First | 13 months |
| anthropic-device-id | Security | claude.ai, .console.anthropic.com | First | 10 months |
| anthropic-consent-preferences | Security | .anthropic.com, .claude.ai, claude.dev | First | 1 year |
| console-sidebar-expanded | Preferences | .anthropic.com, .claude.ai | First | 1 year |
| user-sidebar-visible-on-load | Preferences | .claude.ai | First | 1 year |
| cai_touch | Security | .claude.ai | First | 1 year |
| __stripe_mid | Security | .anthropic.com, .claude.ai | Stripe | 1 year |
| __cf_bm | Security | .anthropic.com, claude.ai, .console.anthropic.com | Cloudflare | 30 minutes |
| cf_clearance | Security | .anthropic.com, claude.ai, .console.anthropic.com | Cloudflare | 1 year |
| Google security cookies (various) | Functionality and Security | .google.com | Google | various |
| intercom-device-id-####### | Functionality and Security | .anthropic.com, .claude.ai | Intercom | 9 months |
| intercom-id-####### | Support Preferences | .anthropic.com, .claude.ai | Intercom | 1 week |
| intercom-session-####### | Support Preferences | .anthropic.com, .claude.ai | Intercom | 1 week |
| __Secure-ROLLOUT_TOKEN | Functionality | .anthropic.com, .claude.com | YouTube | 6 months |
| __Secure-YEC | Security | .anthropic.com, .claude.com | YouTube | 13 months |
| __Secure-YENID | Security | .anthropic.com, .claude.com | YouTube | 13 months |
| __Secure-YNID | Support Preferences | .anthropic.com, .claude.com | YouTube | 6 months |
| VISITOR_INFO1_LIVE | Security, Advertising | .anthropic.com, .claude.com | YouTube | 6 months |
| VISITOR_PRIVACY_METADATA | Functionality | .anthropic.com, .claude.com | YouTube | 6 months |
| YSC | Security | .anthropic.com, .claude.com | YouTube | Session |
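
The Domain and Lifespan columns roughly correspond to attributes of a standard Set-Cookie header. Here is a minimal sketch of that mapping, using two entries from the table. The helper name `build_set_cookie` and the placeholder value are for illustration; the real cookies may use `Expires` instead of `Max-Age` and may carry other attributes.

```python
from datetime import timedelta
from http.cookies import SimpleCookie
from typing import Optional


def build_set_cookie(name: str, domain: str, lifespan: Optional[timedelta]) -> str:
    """Hypothetical helper: return a Set-Cookie value for one table entry."""
    jar = SimpleCookie()
    jar[name] = "placeholder"  # stands in for the real cookie value
    morsel = jar[name]
    morsel["domain"] = domain  # the Domain column
    if lifespan is not None:
        # A fixed Lifespan is expressed in seconds as Max-Age.
        morsel["max-age"] = int(lifespan.total_seconds())
    # With no Max-Age or Expires, the cookie is a session cookie.
    return morsel.OutputString()


print(build_set_cookie("sessionKeyV2", ".claude.ai", timedelta(hours=1)))
# sessionKeyV2=placeholder; Domain=.claude.ai; Max-Age=3600
print(build_set_cookie("YSC", ".anthropic.com", None))
# YSC=placeholder; Domain=.anthropic.com
```

A Lifespan of "Session" means no expiry time is set, so the browser typically discards the cookie when the browsing session ends.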

Analytics Cookies

Analytics cookies are not necessary to deliver our Services, but they help improve their performance, for example by analyzing website traffic or performance, or by helping us understand how you interact with our website or Services. You can control how and when your personal data is shared or used through the options listed under Cookie Settings, including enabling global privacy controls.

| Cookie Name | Purpose | Domain | First or Third Party | Lifespan |
| --- | --- | --- | --- | --- |
| ajs_anonymous_id, ajs_user_id | Performance and Analytics | .anthropic.com, claude.ai | First | 1 year |
| Google Analytics cookies (various) | Performance and Analytics | various | Google | various |
| li_giant | Conversion tracking analytics | .anthropic.com, claude.ai | LinkedIn | 7 days |
| oribi_cookie_test | Conversion tracking analytics | .anthropic.com, claude.ai | LinkedIn | Session |
| oribili_user_guid | Analytics | .anthropic.com, claude.ai | LinkedIn | 1 year |
| ln_or | Analytics | .anthropic.com, claude.ai | LinkedIn | 1 day |

Marketing Cookies

Marketing cookies are not necessary to deliver our Services, but they help us market our Services more effectively to users who we, our service providers, and our business partners believe may be interested in them. They also provide us with aggregated reporting and let us know when marketing content has been shown to you. You can control how and when your personal data is shared or used through the options listed under Cookie Settings, including enabling global privacy controls.

| Cookie Name | Purpose | Domain | First or Third Party | Lifespan |
| --- | --- | --- | --- | --- |
| Google Advertising cookies (various) | Targeted Marketing | various | Google | various |
| _fbc | Targeted Marketing | .anthropic.com, claude.ai | Facebook | 2 years |
| _fbp | Targeted Marketing | .anthropic.com, claude.ai | Facebook | 90 days |
| _rdt_uuid | Targeted Marketing | .anthropic.com, claude.ai | Reddit | 1 year |
| _rdt_cid | Targeted Marketing | .anthropic.com, claude.ai | Reddit | 1 year |
| _ttclid | Targeted Marketing | .anthropic.com, claude.ai | TikTok | 90 days |
| guest_id | Targeted Marketing | .twitter.com | Twitter | 348 days |
| guest_id_ads | Targeted Marketing | .twitter.com | Twitter | 348 days |
| guest_id_marketing | Targeted Marketing | .twitter.com | Twitter | 348 days |
| personalization_id | Targeted Marketing | .twitter.com | Twitter | 348 days |
| muc | Targeted Marketing | .t.co | Twitter | 400 days |
| muc_ads | Targeted Marketing | .t.co | Twitter | 400 days |
| _uetsid | Targeted Marketing | claude.ai, claude.com | Microsoft | 1 day |
| _uetvid | Targeted Marketing | claude.ai, claude.com | Microsoft | 390 days |
| _uetmsclkid | Targeted Marketing | claude.ai, claude.com | Microsoft | 90 days |
| MUID | Targeted Marketing | bing.com | Microsoft | 390 days |

Cookie Settings

You can control how and when your personal data is shared or used in the following ways:

  1. Clicking on "Terms and policies > Privacy choices" in the footer of our main website (anthropic.com)

  2. Clicking on "Settings > Help > Your privacy choices" in the overflow menu of claude.ai

  3. Enabling global privacy controls in your browser
