# How long do you store my data?

*This article covers our consumer products, such as Claude Free, Pro, and Max, including when accounts on those plans use Claude Code. For our commercial products, such as Claude for Work and the Anthropic API, see [here](https://privacy.anthropic.com/en/articles/7996866-how-long-do-you-store-personal-data).*

Anthropic retains your personal data for as long as reasonably necessary for the purposes and criteria outlined in our [Privacy Policy](https://www.anthropic.com/legal/privacy).

## Standard Retention Timeframe

### Controlling Your Chats

You control your chats with Claude and can [delete your conversations](https://privacy.anthropic.com/en/articles/8230524-how-can-i-delete-or-rename-a-conversation) at any time. When you delete a conversation, it is:

- Removed from your chat history immediately

- Deleted from our back-end storage systems within 30 days

### If You Allow Us to Use Your Data to Improve Claude

If you allow us to use your chats or coding sessions to improve Claude, we may retain your data in a de-identified format for up to 5 years in our model training pipelines. This retention period applies only to chats that are started or resumed after the model training setting has been enabled. You can learn more about how our models are trained [here](https://privacy.anthropic.com/en/articles/10023555-how-do-you-use-personal-data-in-model-training).

You can change your model training privacy settings at any time by following [these steps](https://privacy.anthropic.com/en/articles/12109829-how-do-i-change-my-model-improvement-privacy-settings).

If you turn off the model improvement setting, we will not use your previous or new chats or coding sessions for future model training. Additionally, if you delete a chat from your chat history, it will not be used to train future models. However, your data will still be included in model training runs that are already in progress and in models that have already been trained.

Your Incognito chats are not used to improve Claude, even if you have enabled Model Improvement in your [Privacy Settings](https://claude.ai/settings/data-privacy-controls). [Learn more](https://support.anthropic.com/en/articles/12260368-using-incognito-chats) about Incognito chats.
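
The three exclusions described in this section (setting turned off, chat deleted, Incognito chat) can be read as a single "any of these" rule. The following is a minimal sketch of that reading, not Anthropic's actual system; the `Chat` class, its fields, and the function name are hypothetical and exist only for illustration.

```python
from dataclasses import dataclass


# Hypothetical type for illustration only; not part of any Anthropic API.
@dataclass(frozen=True)
class Chat:
    incognito: bool  # True if this is an Incognito chat
    deleted: bool    # True if the user deleted it from chat history


# Hypothetical helper: models only the exclusions stated in this section.
def excluded_from_future_training(chat: Chat, model_improvement_on: bool) -> bool:
    if not model_improvement_on:
        return True  # setting off: previous and new chats are excluded
    if chat.incognito:
        return True  # Incognito is excluded even when the setting is on
    return chat.deleted  # deleted chats are not used to train future models


print(excluded_from_future_training(Chat(incognito=True, deleted=False), True))  # True
```

A result of `False` means only that none of these three exclusions applies. The sketch concerns future training only, so it says nothing about runs already in progress or models already trained.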

## Usage Policy Violations

If our automated trust and safety systems flag your chat or session as violating our [Usage Policy](https://www.anthropic.com/legal/aup), we retain inputs and outputs for up to 2 years and trust and safety classification scores for up to 7 years.

In all cases, we may retain chats and coding sessions as required by law, to resolve disputes, or as necessary to combat violations of our Usage Policy.

## Feedback Data

Where you have provided feedback to us (e.g., by using our thumbs up/down button or sending a bug report), we retain data associated with that submission for 5 years. [Learn more](https://privacy.anthropic.com/en/articles/10023580-is-my-data-used-for-model-training).
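
To see how the periods listed so far translate into calendar dates, here is a rough sketch, not an official calculator. The durations come from this article; the category names and functions are hypothetical. It assumes the caller supplies the date on which the period starts, which the article ties to a specific event only for deletion, and it ignores the legal, dispute, and Usage Policy exceptions.

```python
from datetime import date, timedelta

# Hypothetical category names; durations are the ones stated in the article.
DELETION_DAYS = 30
RETENTION_YEARS = {
    "model_training_deidentified": 5,  # up to 5 years
    "flagged_inputs_outputs": 2,       # up to 2 years
    "flagged_safety_scores": 7,        # up to 7 years
    "feedback": 5,                     # 5 years
}


def add_years(start: date, years: int) -> date:
    try:
        return start.replace(year=start.year + years)
    except ValueError:
        # Assumption: February 29 maps to February 28 in a non-leap year.
        return start.replace(year=start.year + years, day=28)


# Hypothetical helper. Assumption: the period is counted from `start`.
def estimated_end(category: str, start: date) -> date:
    if category == "deleted_chat":
        return start + timedelta(days=DELETION_DAYS)
    return add_years(start, RETENTION_YEARS[category])


print(estimated_end("deleted_chat", date(2025, 1, 15)))  # 2025-02-14
```

Periods described as "up to" or "within" are upper bounds, so for those categories the computed date is the latest point under these assumptions rather than a fixed deletion date.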

## Additional Information

We may anonymize or de-identify your personal data for research or statistical purposes, in which case we may retain this information for longer.

For more information about our privacy practices, please see our [Trust Center](https://trust.anthropic.com/) and [Privacy Policy](https://www.anthropic.com/legal/privacy).