Is my data used for model training?

This article covers our consumer products, such as Claude Free, Pro, and Max, including when accounts on those plans use Claude Code. For our commercial products, such as Claude for Work and the Anthropic API, see here.

We will use your chats and coding sessions (including to improve our models) if any of the following applies:

  1. You choose to allow us to use your chats and coding sessions to improve Claude (learn more here)

  2. Your conversations are flagged for safety review (in which case we may use or analyze them to improve our ability to detect and enforce our Usage Policy, including training models for use by our Safeguards team, consistent with Anthropic’s safety mission)

  3. You otherwise explicitly opt in to training (e.g. by joining our Trusted Tester Program)

The chat and coding session data we may use to improve our models includes the entire related conversation, any content, custom styles, or conversation preferences, and data collected when you use Claude for Chrome. It does not include raw content from connectors (e.g. Google Drive), including remote and local MCP servers, though such data may be included if it’s copied directly into your conversation with Claude.

Incognito chats

Your incognito chats are not used to improve Claude, even if you have enabled Model Improvement in your Privacy Settings. Learn more about incognito chats.

Feedback

When you give us feedback via the thumbs up/down button, we will store the entire related conversation, including any content, custom styles, or conversation preferences, in our secured back-end for up to 5 years. Feedback data does not include raw content from connectors (e.g. Google Drive), including remote and local MCP servers, though such data may be included if it’s copied directly into your conversation with Claude.

We de-link your feedback from your user ID (e.g. email address) before it’s used by Anthropic. We may use your feedback to analyze the effectiveness of our Services, conduct research, study user behavior, and train our AI models as permitted under applicable laws. We do not combine your feedback with your other conversations with Claude.

Here’s an example of what you’ll see when using the thumbs up/down button to provide a feedback report:

[Image: example feedback report]
