We approach data privacy and security holistically, assessing worldwide privacy laws and regulations alongside our customers’ needs in the unique context of artificial intelligence and large language models. Our Privacy Policy, Data Processing Addendum, and Help Center articles explain how Anthropic handles personal data, both when we receive it directly from consumers and when we act as a processor for our customers.
