What is Anthropic’s policy for handling governmental requests for user information?

Updated over a month ago

Trust and transparency are paramount values. Accordingly:

  1. Anthropic does not disclose information about customers or end users of our services in response to government requests, except in accordance with valid legal process (e.g., a validly issued subpoena or warrant). We will make an exception to this policy if we believe there is an emergency that may result in imminent physical harm or death, and providing such information without delay may avert that emergency.

  2. We evaluate each request to ensure that it’s legally valid, and we may reject requests that are overly broad or vague.

  3. We will also notify users if their data is requested, unless we believe we’re legally prohibited from doing so or other rare exceptions apply, including where a child is at risk of harm or in cases of emergency. In particular, if a request seeks data about an API or enterprise customer, we will generally ask the requester to contact that customer in the first instance.
