Deleting Claude accounts

This article covers our consumer products, such as Claude Free, Pro, and Max, including when accounts on those plans use Claude Code. For our commercial products, such as Claude for Work and the Anthropic API, see here.

Please note that if you have a Claude Pro or Max subscription, you will need to cancel it and wait until the end of your current subscription period before you can delete your account.

Once you are logged in, click your initials or name in the lower-left corner and select "Settings." From the Settings page, select "Account."

Considerations for paid Claude accounts

To delete a Claude account with a paid subscription (Pro or Max plan):

  1. Cancel your subscription from your Billing settings.

  2. Wait until the end of your current subscription period.

  3. Once the subscription lapses, proceed with account deletion.

On the Account page, click "Delete Account" and follow the prompts. Please note that deleting your account is permanent, and you will no longer have access to your saved chats. If you wish to keep your data, we recommend exporting it before deletion by following the steps listed here.

If you have multiple accounts associated with the same email address, you'll need to specify which ones you want to delete when you request deletion.

In some cases, you will need to contact our team to delete your account. If this applies to you, it will be noted in your account.

Third-party services

If you access Claude through a third-party service (e.g., Quora’s Poe or Slack), you will need to request account deletion through that service's provider.

To learn more about our retention periods for consumer accounts, see here.
