How can I delete or rename a conversation?

This article is about our consumer products, such as Claude Free, Pro, and Max, including when accounts on those plans use Claude Code. For our commercial products, such as Claude for Work and the Anthropic API, see here.

Deleting and Renaming Individual Conversations

To delete or rename an individual conversation:

  1. Navigate to the conversation you want to delete or rename.

  2. Click on the name of the conversation at the top of the screen.

  3. Select either "Delete" or "Rename" from the options that appear.

Deleting Conversations in Bulk

To delete multiple conversations at once:

  1. Open your Recents by hovering over the left side of the window and selecting "View all".

  2. Hover over each conversation you want to delete and check the selection box that appears.

  3. Once you've selected the conversations to delete, click on the "Delete Selected" button.
