What personal data will be processed by computer use?

This article is about our commercial products, such as Claude for Work and the Anthropic API. For our consumer products, such as Claude Free, Pro, and Max (including when accounts on those plans use Claude Code), see here.

What is Computer Use?

Computer use is a beta feature included in our new models.

With computer use, developers can direct Claude to use computers the way people do: by interpreting screen content, moving a cursor, clicking, and entering text.

Computer use is currently available only to our commercial customers using the Anthropic API, and a developer must build and enable it.
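To illustrate the kind of loop a developer might build, here is a minimal sketch: capture the screen, ask a model for the next action, perform it, and repeat. Every name in it (FakeDesktop, fake_model, Action, run_task, and the field position) is hypothetical. It does not call the Anthropic API or reflect its request format, and a small dictionary stands in for a real screenshot.

```python
from dataclasses import dataclass
from typing import List, Optional, Tuple

# Hypothetical on-screen location of a text field.
FIELD_POSITION = (120, 80)


@dataclass
class Action:
    """Hypothetical action: "move", "click", "type", or "done"."""
    kind: str
    position: Optional[Tuple[int, int]] = None
    text: Optional[str] = None


class FakeDesktop:
    """Hypothetical stand-in for the computer being controlled."""

    def __init__(self) -> None:
        self.cursor = (0, 0)
        self.focused = False
        self.field = ""

    def screenshot(self) -> dict:
        # Assumption: a dictionary replaces the image a real setup would capture.
        return {"cursor": self.cursor, "focused": self.focused, "field": self.field}

    def perform(self, action: Action) -> None:
        if action.kind == "move":
            self.cursor = action.position
        elif action.kind == "click":
            # A click focuses the field only if the cursor is over it.
            self.focused = self.cursor == FIELD_POSITION
        elif action.kind == "type" and self.focused:
            self.field = action.text


def fake_model(text_to_enter: str, screen: dict) -> Action:
    """Hypothetical stand-in for the model: picks an action from the screen state."""
    if screen["cursor"] != FIELD_POSITION:
        return Action("move", position=FIELD_POSITION)
    if not screen["focused"]:
        return Action("click")
    if screen["field"] != text_to_enter:
        return Action("type", text=text_to_enter)
    return Action("done")


def run_task(desktop: FakeDesktop, text_to_enter: str, max_steps: int = 10) -> List[str]:
    """Repeat screenshot, decide, act until done; return the actions performed."""
    performed = []
    for _ in range(max_steps):  # The cap prevents an endless loop.
        action = fake_model(text_to_enter, desktop.screenshot())
        if action.kind == "done":
            break
        desktop.perform(action)
        performed.append(action.kind)
    return performed


desktop = FakeDesktop()
steps = run_task(desktop, "hello")
print(steps)  # ['move', 'click', 'type']
```

In this sketch the model never touches the computer directly: it sees only the captured screen and the user's request, while the developer's code carries out each action.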

What Personal Data May Be Processed by Computer Use?

When prompted by a user, computer use will collect and process screenshots of the computer's display, along with the user's Inputs and Outputs. Claude uses these screenshots to interpret and interact with the interface. Anthropic will not collect any additional data from the user's computer interface.

When you use our commercial products (e.g., Claude for Work or the Anthropic API), Anthropic does not use your Inputs or Outputs to train our models unless you explicitly report materials to us or have otherwise opted in to training (e.g., through the Development Partner Program). Read more here.

By default, Anthropic will automatically delete all screenshots from our backend within 30 days, unless the customer and Anthropic have agreed to different terms. Anthropic retains this data to help enforce our Usage Policy. Learn more.

For more information about computer use, please see our Announcement and Docs.