What personal data is collected when using dictation on the Claude mobile apps?

This article is about our consumer products, such as Claude Free, Pro, and Max, including when accounts on those plans use Claude Code. For our commercial products, such as Claude for Work and the Anthropic API, see here.

Dictation allows you to speak your prompt to Claude. Your spoken words are converted to text, which is then used to prompt Claude as if you had typed it. Learn more about using dictation here.

After converting your speech to text, we delete your audio recording, but the text of your chat is retained in accordance with our retention periods.

We do not use your voice for training our models. If you have allowed us to use your chats or coding sessions to improve Claude, the transcribed text may be used in accordance with your privacy settings. Learn more.

Learn more about our privacy practices by visiting our Privacy Policy and Privacy Center.
