What personal data is collected when using dictation on the Claude Mobile Apps?

This article is about our commercial products (e.g., Claude for Work and the Anthropic API). For our consumer products (e.g., Claude Free, Pro, and Max, including when using Claude Code with those accounts), see here.

Dictation lets you speak your prompt to Claude. Your spoken words are converted to text, which is then used to prompt Claude as if you had typed it. Learn more about using dictation here.

After converting your speech input to text, we delete your audio recording. The text of your chat is retained in accordance with our retention periods.

We do not use your voice for training our models.

Learn more about our privacy practices by visiting our Privacy Policy and Privacy Center.
