Updates to our Privacy Policy

At Anthropic, we regularly review and update our Privacy Policy to better protect and inform you. As our products evolve, we will keep you informed of the changes here.

Summary of changes to our Privacy Policy, effective January 12, 2026

We’ve made two minor updates:

  1. Added a link to our new Consumer Health Data Privacy Policy, which applies to users in US states with consumer health data laws who choose to integrate third-party health applications with Claude.

  2. Consolidated our regional supplemental disclosures under Section 11 of our Privacy Policy.

Summary of changes to our Privacy Policy, effective October 8th, 2025

We’ve made two minor updates: we moved the effective date of the previous changes to the Privacy Policy from September 28 to October 8, and we clarified language in Section 10 related to how we communicate with users and promote our Services.

Summary of changes to our Privacy Policy, effective September 28th, 2025

Model Training

For users of our consumer products (Claude Free, Pro, and Max, and when using Claude Code with these accounts), we may use your chats and coding sessions to improve Claude if you choose to allow us to. Learn more here.

We’ve updated our “Notice on Model Training” and renamed it the “Non-User Privacy Policy”.

Updated Data Retention Period

If you choose to allow us to use your data to improve Claude, we’ll retain this data for 5 years. This retention period also applies to feedback shared with us (for example, through our thumbs up/down button). Learn more here.

Technical Information

We’ve added “Technical Information”, which includes your device location, to Section 10 (Legal Bases for Processing) of our Privacy Policy. When you choose to share your location with Claude, we will use it to help find information relevant to your query (such as restaurant recommendations for a particular city). Learn more here.

Summary of changes to our Privacy Policy, effective May 1, 2025

We’ve added a reference to the Development Partner Program in Section 10 (Legal Bases of Processing).

Summary of changes to our Privacy Policy, effective February 19, 2025

We’ve made minor updates to clarify how our users can use our services (including optional features like integrating with other applications and sharing content with others).

Summary of changes to our Privacy Policy, effective December 17, 2024

You will see that we have:

  • Updated our wording to give more relevant examples of the instances in which Anthropic acts as a data processor when processing personal data on behalf of our commercial users

  • Included a link to our new Notice on Model Training (more details below)

  • Updated our wording to better reflect the variety of interaction methods available with Claude (such as dictation)

  • Clarified potential areas of ambiguity in the previous wording of Section 10 (Legal Bases for Processing). These changes are non-substantive clarifications to better describe our current practices and do not stem from any changes to our data processing activities

  • Reorganized some of the sections to make content easier to read (again without changing the substance of any of our disclosures)

  • Expanded Section 12 (Supplemental Disclosures for Residents of Brazil) to reflect our use of Standard Contractual Clauses (SCCs) for international data transfers outside of Brazil

We have published a new Notice on Model Training to explain how our large language models are “trained” and how personal data obtained from third-party sources may be used as part of the training process. This notice also describes the ways in which personal data of individuals who are not registered users of our services may incidentally be processed as part of our services, and the privacy rights such individuals may have with respect to their personal data.

Previous Versions

You can view the previous version of our Privacy Policy using the Previous Version link at the top of the policy page. For reference, we’ve linked to all previous versions of our Privacy Policy below:
