Configure custom data retention controls for Enterprise plans

Updated this week

This feature is available to Enterprise plan customers. To set custom retention periods for your organization, you must have the Primary Owner or Owner role.

This article is about our commercial products, such as Claude for Work and the Anthropic API. For our consumer products, such as Claude Free, Pro, and Max (including when accounts on those plans use Claude Code), see here.

Custom data retention controls allow organizations to manage how long Claude stores conversation and project data. This article explains how to set up and manage data retention periods for your organization.

How data retention works

Data retention is based on the last observed activity:

  • For chats: The retention period starts at the time of the last message in the conversation.

  • For projects: The retention period starts at the time the project was last updated (creating a chat or modifying the project knowledge base counts as an update).

    • Note that a custom retention period set for projects supersedes a custom retention period set for chats.
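
The rules above can be sketched in Python to show which timestamp and which period apply to a given chat. This is a minimal sketch, not Anthropic's implementation or API: the Chat and Project types, their fields, and the retention_clock function are hypothetical.

```python
from dataclasses import dataclass
from datetime import datetime, timezone
from typing import Optional


# Hypothetical types, for illustration only.
@dataclass
class Project:
    last_updated: datetime  # includes chat creation or knowledge base modifications


@dataclass
class Chat:
    last_message_at: datetime
    project: Optional[Project] = None  # None for a standalone chat


def retention_clock(
    chat: Chat, chat_days: Optional[int], project_days: Optional[int]
) -> tuple[datetime, Optional[int]]:
    """Return (start of the retention period, length in days or None)."""
    # A project period, when set, supersedes the chat period.
    if chat.project is not None and project_days is not None:
        return chat.project.last_updated, project_days
    return chat.last_message_at, chat_days


project = Project(last_updated=datetime(2025, 4, 10, tzinfo=timezone.utc))
chat = Chat(datetime(2025, 3, 1, 15, tzinfo=timezone.utc), project)

start, days = retention_clock(chat, chat_days=30, project_days=90)
print(start.date(), days)  # 2025-04-10 90
```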

The minimum retention period is 30 days, and each month is counted as 30 days. For example, a three-month retention period equals 90 days.
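
The month-to-day conversion and the 30-day minimum can be expressed as a short calculation. The retention_days helper below is hypothetical and only mirrors the arithmetic described here.

```python
DAYS_PER_MONTH = 30      # every month counts as 30 days
MIN_RETENTION_DAYS = 30  # shortest allowed retention period


def retention_days(months: int) -> int:
    """Hypothetical helper: convert a period in months to days."""
    days = months * DAYS_PER_MONTH
    if days < MIN_RETENTION_DAYS:
        raise ValueError("retention period must be at least 30 days")
    return days


print(retention_days(3))   # 90
print(retention_days(12))  # 360
```

Because months are fixed at 30 days, a twelve-month period works out to 360 days, slightly shorter than a calendar year.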

What gets deleted

When data reaches the end of its retention period:

  • For chats: Each expired chat (including chats within projects) is deleted, along with any artifacts in that chat.

  • For projects: Each expired project is deleted, along with any chats and artifacts in that project.
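
Deletion cascades from a container to its contents, which the following sketch illustrates. The types, function names, and sample item names are all hypothetical; the code only lists what would be removed together.

```python
from dataclasses import dataclass, field


# Hypothetical types, for illustration only.
@dataclass
class Chat:
    name: str
    artifacts: list[str] = field(default_factory=list)


@dataclass
class Project:
    name: str
    chats: list[Chat] = field(default_factory=list)


def deleted_with_chat(chat: Chat) -> list[str]:
    """An expired chat takes its artifacts with it."""
    return [chat.name, *chat.artifacts]


def deleted_with_project(project: Project) -> list[str]:
    """An expired project takes its chats and their artifacts with it."""
    removed = [project.name]
    for chat in project.chats:
        removed.extend(deleted_with_chat(chat))
    return removed


roadmap = Project("roadmap", [Chat("kickoff", ["agenda"]), Chat("review")])
print(deleted_with_project(roadmap))
# ['roadmap', 'kickoff', 'agenda', 'review']
```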

Important considerations

  • Deletion occurs at midnight UTC on the scheduled day.

  • Data is retained indefinitely unless you set a custom retention period.

  • When you change retention settings, any data that falls outside the new retention period is deleted as soon as you save.

  • Data past its retention period is permanently deleted and cannot be recovered.
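
Because saving a shorter period deletes older data immediately and permanently, it can help to estimate the impact first. This minimal sketch assumes you have your own record of last-activity timestamps; the outside_retention function and the sample data are hypothetical.

```python
from datetime import datetime, timedelta, timezone
from typing import Optional


def outside_retention(
    last_activity: dict[str, datetime], days: Optional[int], now: datetime
) -> list[str]:
    """Hypothetical helper: names of items older than the given period."""
    if days is None:
        return []  # no custom period: data is retained indefinitely
    cutoff = now - timedelta(days=days)
    return sorted(name for name, ts in last_activity.items() if ts < cutoff)


# Hypothetical sample data.
activity = {
    "january-chat": datetime(2025, 1, 15, tzinfo=timezone.utc),
    "april-chat": datetime(2025, 4, 15, tzinfo=timezone.utc),
    "may-chat": datetime(2025, 5, 20, tzinfo=timezone.utc),
}
now = datetime(2025, 6, 1, tzinfo=timezone.utc)

print(outside_retention(activity, 90, now))  # ['january-chat']
print(outside_retention(activity, 30, now))  # ['april-chat', 'january-chat']
```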

Setting up data retention

To set custom retention periods:

  1. Log in to your Enterprise plan account as a Primary Owner or Owner.

  2. Set your desired retention period (minimum 30 days).

  3. Save your changes.

Example retention calculation

If a conversation’s last message is at 3PM UTC on March 1 with a 30-day retention period, the deletion will occur at midnight UTC on March 31.
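
One way to reproduce this date is to take the UTC calendar date of the last activity and add the retention period. This is a sketch consistent with the example: the scheduled_deletion_date function is hypothetical, the year 2025 is arbitrary, and the code returns only the scheduled day rather than an exact deletion time.

```python
from datetime import date, datetime, timedelta, timezone


def scheduled_deletion_date(last_activity: datetime, days: int) -> date:
    """Hypothetical helper: the UTC day on which deletion is scheduled."""
    if last_activity.tzinfo is None:
        raise ValueError("last_activity must be timezone-aware")
    utc_day = last_activity.astimezone(timezone.utc).date()
    return utc_day + timedelta(days=days)


# 3 PM UTC on March 1 with a 30-day period (the year is arbitrary).
last_message = datetime(2025, 3, 1, 15, tzinfo=timezone.utc)
print(scheduled_deletion_date(last_message, 30))  # 2025-03-31
```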

Monitoring retention-related activities

All retention-related actions and changes are automatically recorded in audit logs. Use these logs to monitor changes to retention settings and data deletion events.
