How does Anthropic protect the personal data of Claude users?

Updated over a month ago

This article is about our consumer products, such as Claude Free, Pro, and Max, including when accounts on those plans use Claude Code. For our commercial products, such as Claude for Work and the Anthropic API, see here.

At Anthropic, we're committed to protecting your privacy and securing your data. Here's how we keep your information safe:

Your Data Protection

  • Encryption: Your data is automatically encrypted both in transit and at rest (while stored).

  • Limited Access: By default, Anthropic employees cannot access your conversations unless:

    • You explicitly consent to share your data with us as part of giving us feedback.

    • Review is needed to enforce our Usage Policy. In such cases, your conversation data is protected through strict access controls: only designated members of our Trust & Safety team may access it, on a need-to-know basis, as part of their evaluation process.
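
The limited-access rule above can be read as "deny by default, with two exceptions." Here is a minimal sketch of that logic, for illustration only and not Anthropic's actual system. All names (Purpose, AccessRequest, may_access, and the fields) are hypothetical.

```python
from dataclasses import dataclass
from enum import Enum, auto


class Purpose(Enum):
    """Hypothetical reasons an employee might request access."""
    FEEDBACK = auto()
    POLICY_REVIEW = auto()
    OTHER = auto()


@dataclass(frozen=True)
class AccessRequest:
    """Hypothetical request record; every flag defaults to False."""
    purpose: Purpose
    user_consented: bool = False
    designated_trust_and_safety: bool = False
    need_to_know: bool = False


def may_access(request: AccessRequest) -> bool:
    """Return True only if one of the two exceptions applies."""
    if request.purpose is Purpose.FEEDBACK:
        # Exception 1: the user explicitly consented when giving feedback.
        return request.user_consented
    if request.purpose is Purpose.POLICY_REVIEW:
        # Exception 2: requires both a designated reviewer and a need to know.
        return request.designated_trust_and_safety and request.need_to_know
    # Default: any other purpose is denied.
    return False
```

In this sketch, belonging to the designated team is not enough on its own: a policy review request without a need to know is still denied.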

Our Security Measures

We use a variety of industry-standard security measures to protect your data, including but not limited to:

System Security

  • Regular security monitoring and vulnerability checks.

  • Up-to-date anti-malware protection.

  • Secure remote access requiring multi-factor authentication.

  • Strict password policies and unique login credentials.

  • Mobile device management policies.

  • Network segmentation.
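
To illustrate the multi-factor authentication item above, here is a minimal sketch in which a login needs both a correct password and a second factor. It assumes time-based one-time passwords (TOTP, RFC 6238) as that second factor, which is only one common option; this article does not say which method is used. The function names are hypothetical.

```python
import hashlib
import hmac
import struct


def totp(secret: bytes, unix_time: int, step: int = 30, digits: int = 6) -> str:
    """Compute an RFC 6238 TOTP code (assumed second factor, HMAC-SHA1)."""
    # The counter is the number of whole time steps since the Unix epoch.
    counter = struct.pack(">Q", unix_time // step)
    digest = hmac.new(secret, counter, hashlib.sha1).digest()
    # Dynamic truncation: the low 4 bits of the last byte pick a 4-byte window.
    offset = digest[-1] & 0x0F
    value = struct.unpack(">I", digest[offset:offset + 4])[0] & 0x7FFFFFFF
    return str(value % 10 ** digits).zfill(digits)


def allow_remote_login(password_ok: bool, code: str, secret: bytes, unix_time: int) -> bool:
    """Hypothetical check: both factors must pass."""
    expected = totp(secret, unix_time)
    # compare_digest reduces timing leaks when comparing the codes.
    code_ok = hmac.compare_digest(code.encode(), expected.encode())
    return password_ok and code_ok
```

Because both factors are required, a stolen password alone would not grant access in this sketch.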

Organizational Security

  • Annual security and privacy training for all employees.

  • Regular security assessments.

  • Comprehensive system inventory management.

  • Secure company device management policies.

  • Employee access to systems based on the principle of least privilege.
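
Least privilege means each person holds only the permissions their work requires. A minimal sketch of the idea follows, assuming role-based access control as the mechanism; the roles, permissions, and function names are hypothetical and do not describe Anthropic's internal systems.

```python
from collections.abc import Iterable

# Hypothetical roles, each listing only the permissions that role needs.
ROLE_PERMISSIONS: dict[str, frozenset[str]] = {
    "device_admin": frozenset({"devices:read", "devices:write"}),
    "inventory_auditor": frozenset({"inventory:read"}),
}


def is_allowed(roles: Iterable[str], permission: str) -> bool:
    """Grant a permission only if one of the given roles explicitly lists it."""
    # Unknown roles map to an empty set, so they grant nothing.
    return any(permission in ROLE_PERMISSIONS.get(role, frozenset()) for role in roles)
```

Here an inventory auditor can read the inventory but cannot change devices, and someone with no role can do nothing.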

International Data Transfers

As a global company, we may process data in the different countries where we or our partners operate. When transferring data outside the European Economic Area (EEA) or the UK, we ensure protection through:

  • Adequacy Decisions: Transfers to countries recognized by the European Commission as having adequate data protection standards.

  • Standard Contractual Clauses (SCCs): Legal agreements with our partners that include SCCs to ensure appropriate data protection standards are in place.
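
The two safeguards above can be sketched as a simple lookup. The function name and the country and partner labels are hypothetical placeholders.

```python
def transfer_safeguards(
    destination: str,
    partner: str,
    adequate_countries: set[str],
    partners_with_sccs: set[str],
) -> list[str]:
    """List the safeguards for a transfer outside the EEA or UK (hypothetical helper)."""
    safeguards = []
    # An adequacy decision for the destination country.
    if destination in adequate_countries:
        safeguards.append("adequacy decision")
    # An agreement with the partner that includes SCCs.
    if partner in partners_with_sccs:
        safeguards.append("standard contractual clauses")
    return safeguards


# Placeholder data, not real adequacy or partner lists.
adequate = {"country-a"}
scc_partners = {"partner-x"}
safeguards = transfer_safeguards("country-b", "partner-x", adequate, scc_partners)
```

Note that adequacy decisions attach to the destination country, while SCCs attach to the agreement with a specific partner.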
