Share and unshare chats

Chats with Claude are private by default, but you can create a snapshot of a conversation and share it through a direct link. This guide explains how to share and unshare chats.

Share chats

To share a chat:

  1. Click "Share" in the upper right corner of your chat. If you don't see it, click the three-dot menu "···" next to the chat's title and select "Share session" or "Share chat."

  2. Click "Copy link" in the pop-out to copy a shareable link.

If you share a chat with a public link, anyone with the link can view the chat snapshot. To invite only certain people by email, see Share a chat with specific people. The chat snapshot includes all messages that were sent before you shared the chat, including any artifacts. Messages you send afterward stay private unless you open the share dialog and click "Update shared chat."
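
It may help to think of a shared chat as a copy taken at one moment. The following is a minimal sketch of that behavior, not Claude's actual implementation or API. The Chat class and its method names are hypothetical, and messages are simplified to plain strings.

```python
class Chat:
    """Hypothetical model of snapshot behavior (not a real Claude API)."""

    def __init__(self):
        self.messages = []     # the live conversation
        self._snapshot = None  # None means the chat has not been shared

    def send(self, text):
        # New messages go only to the live conversation.
        self.messages.append(text)

    def share(self):
        # Copy the list so later messages don't appear in the snapshot.
        self._snapshot = list(self.messages)

    def update_shared_chat(self):
        # Assumption: updating simply takes a fresh copy of the conversation.
        if self._snapshot is not None:
            self.share()

    def view_shared(self):
        # What someone with the link would see, or None if nothing is shared.
        return None if self._snapshot is None else list(self._snapshot)


chat = Chat()
chat.send("first question")
chat.share()
chat.send("follow-up")
print(chat.view_shared())  # ['first question']

chat.update_shared_chat()
print(chat.view_shared())  # ['first question', 'follow-up']
```

In this sketch, the follow-up message stays out of the shared view until the snapshot is updated.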

Note: Users on Team and Enterprise plans can't share chats publicly. By default, they can share only with other members of the same organization. An admin can also allow them to invite specific people outside it. Learn more in Share a chat with specific people and Project visibility and sharing.

Share chats with files or MCP integrations

Before you share a chat that includes uploaded files or MCP (Model Context Protocol) integrations, check what the shared snapshot does and doesn't include.

Attached files: If you share a chat that contains an attached file, the file itself isn't included in the shared snapshot and remains private, with one exception: on Team and Enterprise plans, members of your organization may be able to open the chat's files and continue the chat on their own. If they continue it, they keep a copy of its files.

MCP tool calls: If you share a chat that uses MCP integrations, the raw data retrieved from MCP tool calls is hidden in the shared snapshot and stays private.

If Claude used your linked accounts in Personal Finance, the snapshot shows your messages and Claude’s responses, including any figures from your accounts. It can also show a chart or artifact that Claude made, figures included. Learn more in Use Personal Finance in Claude.
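
The rules in this section can be sketched as a simple filter. This is only an illustration, not Claude's actual implementation. The function name, the item kinds, the plan names, and the org_file_access flag are all hypothetical. The flag stands in for whatever conditions let organization members open a chat's files.

```python
# Hypothetical labels used only for this illustration.
ALWAYS_VISIBLE = {"message", "artifact"}
ORG_PLANS = {"team", "enterprise"}


def visible_items(items, plan, viewer_in_org=False, org_file_access=False):
    """Return the (kind, content) pairs a viewer of the shared chat could see."""
    # Assumption: the file exception needs an org plan, an org member,
    # and file access being available for this chat.
    files_allowed = plan in ORG_PLANS and viewer_in_org and org_file_access

    visible = []
    for kind, content in items:
        if kind in ALWAYS_VISIBLE or (kind == "file" and files_allowed):
            visible.append((kind, content))
        # Anything else, such as raw MCP tool data, is left out.
    return visible


chat_items = [
    ("message", "How much did I spend on groceries?"),
    ("mcp_raw", "raw tool call output"),
    ("message", "Here is your grocery total."),
    ("file", "example.pdf"),
]

print([kind for kind, _ in visible_items(chat_items, plan="individual")])
# ['message', 'message']
```

The filter looks only at the kind of item, not at what it says. In this sketch, a figure that Claude repeats in a response or an artifact is visible even though the raw tool data is not.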

Unshare chats

To unshare a chat:

  1. Click "Share" in the upper right corner of your chat. If you don't see it, click the three-dot menu "···" next to the chat's title and select "Share session" or "Share chat."

  2. Click the visibility dropdown.

  3. Change the chat from "Public" to "Private" to disable the direct link.

Manage shared chats

To review a log of your shared chats, go to Settings > Privacy, find the Your data section, and click "Manage" next to Shared chats.

This opens the Shared chats modal, which lists the title, date shared, and link for each chat you've previously shared. To revoke access to the last snapshot you shared, click "Unshare" next to the chat.

If you don’t have any shared chat snapshots, the Shared chats modal will show "No shared content found."
