How does Clio analyze usage patterns while protecting user data?

Updated over a month ago

Anthropic analyzes data in aggregated, privacy-preserving ways to learn about the real-world impacts of AI systems and how our products are used, while rigorously protecting user privacy and the confidentiality of sensitive information. One example of this approach is Clio, a system that lets us understand important trends and behaviors without compromising individual privacy or customer confidentiality.

When we use Clio for research purposes or to analyze how our products are being used in aggregate, the system:

  • Automatically anonymizes and aggregates information, extracting only general patterns and trends while omitting private or sensitive details

  • Applies multiple privacy safeguards, including minimum aggregation thresholds and automated verification to ensure results do not reveal information about individuals or small groups of customers

  • Gives Anthropic employees no access to raw user conversations or customer-specific data

  • Limits all insights to broad, aggregate patterns, never analyzing the behavior of any specific individual or customer
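
To show how a minimum aggregation threshold and an automated check can work together, here is a minimal sketch. It is not Clio's actual implementation. It assumes each conversation has already been reduced to a general topic label. The names (`Record`, `passes_privacy_check`, `aggregate`) and the threshold of 3 are hypothetical, and a simple email-address pattern stands in for a real verification step.

```python
import re
from collections import defaultdict
from dataclasses import dataclass

# Assumption: an illustrative threshold, not a value used by Clio.
MIN_ACCOUNTS = 3

# Assumption: an email pattern stands in for a real automated verifier.
EMAIL_PATTERN = re.compile(r"[\w.+-]+@[\w-]+\.[\w.-]+")


@dataclass(frozen=True)
class Record:
    """Hypothetical input: a general topic label with no raw conversation text."""
    account_id: str
    topic: str


def passes_privacy_check(label):
    """Reject any label that contains something resembling an email address."""
    return EMAIL_PATTERN.search(label) is None


def aggregate(records, min_accounts=MIN_ACCOUNTS):
    """Return topic counts, keeping only common topics that pass the check."""
    accounts = defaultdict(set)
    counts = defaultdict(int)
    for record in records:
        accounts[record.topic].add(record.account_id)
        counts[record.topic] += 1

    # Account IDs are used only to enforce the threshold; they are not returned.
    return {
        topic: counts[topic]
        for topic, ids in accounts.items()
        if len(ids) >= min_accounts and passes_privacy_check(topic)
    }


# Made-up sample data.
records = [
    Record("a1", "debugging code"),
    Record("a2", "debugging code"),
    Record("a3", "debugging code"),
    Record("a4", "rare hobby"),              # too few accounts
    Record("a5", "email to x@example.com"),  # enough accounts, fails the check
    Record("a6", "email to x@example.com"),
    Record("a7", "email to x@example.com"),
]
print(aggregate(records))  # {'debugging code': 3}
```

In this sketch the two safeguards catch different problems: the threshold drops topics tied to only a few accounts, and the check drops labels that still carry a private detail even when many accounts share them.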

We have extensively tested, audited, and benchmarked Clio to validate that its outputs contain no identifiable private information when it is used for research or aggregate usage analysis. For details on Clio's architecture and our privacy evaluations, please see our research paper.

To further advance our mission, we may also share aggregate, privacy-preserving insights about how our AI systems are used with external audiences or the public. Clio's aggregation thresholds require each insight to represent a meaningful diversity of users and inputs, which guards against identifying any individual’s specific usage patterns.
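
One way to picture a diversity requirement is the minimal sketch that follows, which decides whether a single insight is backed by enough distinct users and inputs to share. It is an illustration, not Clio's actual rule. The function name `is_shareable`, all three limits, and the cap on any one user's share of the samples are assumptions.

```python
from collections import Counter


def is_shareable(samples, min_users=3, min_inputs=3, max_user_share=0.5):
    """Check diversity for one insight, given (user_id, input_id) pairs.

    Assumption: the default limits and the per-user cap are hypothetical.
    """
    if not samples:
        return False

    per_user = Counter(user for user, _ in samples)
    distinct_inputs = {item for _, item in samples}

    # Fraction of all samples contributed by the single most active user.
    top_share = per_user.most_common(1)[0][1] / len(samples)

    return (
        len(per_user) >= min_users
        and len(distinct_inputs) >= min_inputs
        and top_share <= max_user_share
    )


# Made-up sample data.
diverse = [("u1", "q1"), ("u2", "q2"), ("u3", "q3"), ("u4", "q4")]
dominated = [("u1", f"q{i}") for i in range(8)] + [("u2", "q8"), ("u3", "q9")]
repeated = [("u1", "q1"), ("u2", "q1"), ("u3", "q1")]

print(is_shareable(diverse))    # True
print(is_shareable(dominated))  # False: one user supplies 8 of 10 samples
print(is_shareable(repeated))   # False: only one distinct input
```

Counting distinct users alone would accept both failing cases, which is why the sketch also looks at the variety of inputs and at how much any one user contributes.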

As described in our research paper, we also use a different version of Clio to improve our safety systems. Results from these safety-focused Clio runs can be linked back to individual accounts, so we enforce strict access controls that allow only a small number of authorized staff to view them.
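
As a rough illustration of this kind of restriction, the minimal sketch here gates account-linked results behind a deny-by-default allowlist. It does not describe Anthropic's actual access controls; the allowlist approach, the names (`SafetyResult`, `view_result`, `AUTHORIZED_STAFF`), and the IDs are all assumptions.

```python
from dataclasses import dataclass

# Assumption: a hypothetical allowlist stands in for a real access-control system.
AUTHORIZED_STAFF = frozenset({"reviewer-1", "reviewer-2"})


@dataclass(frozen=True)
class SafetyResult:
    """Hypothetical result that keeps its link to individual accounts."""
    summary: str
    account_ids: tuple


def view_result(result, staff_id, authorized=AUTHORIZED_STAFF):
    """Return the result only if staff_id is on the allowlist."""
    if staff_id not in authorized:
        # Deny by default: anyone not explicitly listed is refused.
        raise PermissionError(f"{staff_id} may not view safety results")
    return result


# Made-up sample data.
result = SafetyResult("example finding", ("a1", "a2"))
print(view_result(result, "reviewer-1").account_ids)  # ('a1', 'a2')

try:
    view_result(result, "someone-else")
except PermissionError as error:
    print(error)  # someone-else may not view safety results
```

Because such results stay linked to accounts, the protection in this sketch comes from restricting who can view them rather than from aggregation.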
