How does Clio analyze usage patterns while protecting user data?

Anthropic performs aggregated, privacy-preserving data analysis to understand the real-world impacts of AI systems and how our products are used, while rigorously protecting user privacy and the confidentiality of sensitive information. One example of this approach is Clio, a system that lets us identify important trends and behaviors without compromising individual privacy or customer confidentiality.

When we use Clio for research purposes or to analyze how our products are being used in aggregate, the system:

  • Automatically anonymizes and aggregates information, extracting only general patterns and trends while omitting private or sensitive details

  • Applies multiple privacy safeguards, including minimum aggregation thresholds and automated verification to ensure results do not reveal information about individuals or small groups of customers

  • Gives Anthropic employees no access to raw user conversations or customer-specific data

  • Limits all insights to broad, aggregate patterns, never analyzing the behavior of any specific individual or customer
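
The safeguards above can be pictured with a minimal sketch, which is an illustration and not Clio's actual code. It assumes each conversation has already been reduced to a general topic label. The function name, the threshold of 3, and the email pattern (a simple stand-in for the automated verification step) are all hypothetical.

```python
import re
from collections import defaultdict

# Assumption: illustrative threshold, not the value Clio uses.
MIN_GROUP_SIZE = 3

# Assumption: an email regex stands in for automated verification.
EMAIL = re.compile(r"[\w.+-]+@[\w-]+\.[\w.-]+")


def summarize(records):
    """Hypothetical helper: turn (user_id, topic) pairs into aggregate counts."""
    users_by_topic = defaultdict(set)
    for user_id, topic in records:
        users_by_topic[topic].add(user_id)

    report = {}
    for topic, users in users_by_topic.items():
        if len(users) < MIN_GROUP_SIZE:
            continue  # aggregation threshold: too few users behind this topic
        if EMAIL.search(topic):
            continue  # verification: the label itself contains an email address
        report[topic] = len(users)  # keep only the count, never the user IDs
    return report


records = [
    ("u1", "debugging code"), ("u2", "debugging code"), ("u3", "debugging code"),
    ("u4", "rare hobby"),
    ("u1", "reply to a@example.com"), ("u2", "reply to a@example.com"),
    ("u3", "reply to a@example.com"),
]
print(summarize(records))  # {'debugging code': 3}
```

In this sketch the two checks catch different problems: the threshold removes a topic tied to one person, while verification removes a label that meets the threshold but still contains a private detail.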

We have conducted extensive testing, auditing, and benchmarking to validate that Clio's outputs contain no identifiable private information when it is used for these purposes. For details on Clio's architecture and our privacy evaluations, please see our research paper.

To further advance our mission, we may also share with external audiences or the public aggregate, privacy-preserving insights into how our AI systems are being used. Clio's aggregation thresholds require each insight to represent a meaningful diversity of users and inputs, which guards against identifying any individual's usage patterns.
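
One way such a diversity requirement could work is to count distinct users and distinct inputs separately, as in this minimal sketch. The function name, both minimums, and the normalization of input text are assumptions made for illustration rather than details of Clio.

```python
def is_shareable(conversations, min_users=3, min_inputs=3):
    """Hypothetical check on the (user_id, text) pairs behind one insight.

    Assumption: both minimums are illustrative values.
    """
    users = {user_id for user_id, _ in conversations}
    # Assumption: trimming and lowercasing treats trivial variants as one input.
    inputs = {text.strip().lower() for _, text in conversations}
    return len(users) >= min_users and len(inputs) >= min_inputs


one_heavy_user = [("u1", f"question {i}") for i in range(10)]
same_input = [("u1", "Hello"), ("u2", "hello "), ("u3", "HELLO")]
diverse = [("u1", "fix my loop"), ("u2", "explain recursion"), ("u3", "sort a list")]

print(is_shareable(one_heavy_user))  # False: many inputs, one user
print(is_shareable(same_input))      # False: three users, one input
print(is_shareable(diverse))         # True
```

A raw conversation count would pass the first case, even though all ten conversations describe a single person's activity.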

As described in our research paper, we also use a different version of Clio to improve our safety systems. Results from these safety-focused runs can be linked back to individual accounts, so strict access controls allow only a small number of authorized staff to view them.
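
As a rough illustration of that kind of restriction, the sketch below assumes a simple deny-by-default allowlist. The class, function, staff IDs, and the allowlist technique itself are hypothetical and do not describe Anthropic's actual access controls.

```python
from dataclasses import dataclass

# Assumption: a fixed allowlist with made-up staff IDs.
AUTHORIZED_STAFF = frozenset({"reviewer_a", "reviewer_b"})


@dataclass(frozen=True)
class SafetyResult:
    """Hypothetical result that stays linked to individual accounts."""
    category: str
    account_ids: tuple


def view_result(staff_id, result):
    """Return the result only to allowlisted staff; deny everyone else."""
    if staff_id not in AUTHORIZED_STAFF:
        raise PermissionError(f"{staff_id} may not view account-linked results")
    return result


result = SafetyResult("spam", ("acct_1", "acct_2"))
print(view_result("reviewer_a", result).account_ids)  # ('acct_1', 'acct_2')
```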
