How can I delete or rename a conversation?

Deleting and Renaming Individual Conversations

To delete or rename an individual conversation:

  1. Navigate to the conversation you want to delete or rename.

  2. Click the conversation's name at the top of the screen.

  3. Select either "Delete" or "Rename" from the options that appear:

Screenshot+2023-08-08+at+2.36.05+PM.png (552×232)

Deleting Conversations in Bulk

To delete multiple conversations at once:

  1. Open your Recents by hovering over the left side of the window and selecting "View all".

  2. Hover over each conversation you want to delete and check the selection box that appears.

  3. Once you've selected all the conversations to delete, click the "Delete Selected" button.
