Does Claude use my team members’ location?

This article is about our commercial products, such as Claude for Work and the Anthropic API. For our consumer products, such as Claude Free, Pro, and Max (including when accounts on those plans use Claude Code), see here.

Optional Collection for Product Features

When members of your team or organization use product features that benefit from location data (for example, asking Claude to find local results with web search), Claude may use their IP address to determine a coarse-grained location (city/region level). Anthropic currently does not collect precise location data (e.g., location inferred from GPS, Wi-Fi, or Bluetooth) from our users.

As an administrator, you can go to your settings (Enterprise Plan settings, Team Plan settings) to stop location data from being used to enhance product features like web search.

Team members can also go to their own settings to stop their individual location data from being used to enhance product features like web search.

Mandatory Collection for Security / Anti-Abuse

Anthropic uses IP addresses and other signals to infer coarse-grained location (country/region level) to ensure that usage of Claude complies with our terms, to prevent abuse, and to show users the features available in their region. This use is necessary to protect our users and business and cannot be toggled off. Please refer to our Privacy Policy to learn more.
