Does Claude use my location?

This article is about our consumer products, such as Claude Free, Pro, and Max, including when accounts on those plans use Claude Code. For our commercial products, such as Claude for Work and the Anthropic API, see here.

Optional Collection for Product Features

When you use product features that benefit from location data (for example, asking Claude to find local results with web search), Claude may use your IP address to determine your coarse-grained location (city/region level).

From your privacy dashboard, you can disable the use of location data to enhance product features like web search. Claude's access to location data on non-web surfaces (e.g., the mobile app and browser extension) is managed at the device level.

Mandatory Collection for Platform Security and Anti-Abuse

Anthropic uses your IP address and other signals to infer coarse-grained location (country/region level) to ensure that use of Claude complies with our terms, prevent abuse, and show users the features available in their region. This use is necessary to protect our users and business and cannot be toggled off. Please refer to our Privacy Policy to learn more.
