Who owns and manages the data of my Claude for Education account?

Updated yesterday

This article provides important information about the Claude for Education account you have through your university’s Claude for Education partnership. It covers the details about data access and control that were shared with you when your account was set up.

This article is about Claude for Education (a commercial product). For more information about our other commercial products, such as Claude for Work and the Anthropic API, see here. For our consumer products, such as Claude Free, Pro, and Max (including when accounts on those plans use Claude Code), see here.

Default Settings and Account Management

Your university’s designated Primary Owner manages your Claude for Education account and all associated data.

On Claude for Education, the following capabilities are disabled by default:

  • Primary Owner Data Exports

  • Audit Log

  • Thumbs Feedback

These settings reflect Anthropic’s default approach to Claude for Education, but we understand that universities may have legitimate needs to access data. In these situations, the Primary Owner must contact Anthropic support to request that access be enabled.

The access a Primary Owner can request includes data exports of your user data, which may contain your conversations with Claude, uploaded files, and usage patterns. Primary Owners can also remove your access to the Claude for Education account if necessary.

Your organization determines which Claude services and features you can access in your Claude for Education account, and it may choose to limit certain functionality.

Governing Agreements

Your use of your Claude for Education account is governed by the agreement between Anthropic and your university. Please contact your Claude for Education administrator for details of this agreement.

Anthropic’s Privacy Policy describes how we collect, use, and share personal information when acting as a data controller in providing the Claude services to your university. However, the Anthropic Consumer Terms of Service and Privacy Policy do not apply to the use of the Claude for Education plan where Anthropic acts as the data processor.

Organizational Policies

Your organization may have its own internal policies on the use of Claude for Education. Please refer to your university’s policies for guidance.

Questions

If you have any questions about your Claude for Education account, please contact your university’s administrator(s).