How do I change my model improvement privacy settings?

This article is about our consumer products, such as Claude Free, Pro, and Max, including when accounts on those plans use Claude Code. For our commercial products, such as Claude for Work and the Anthropic API, see here.

If you use our Claude.ai consumer products, you can update your privacy settings at any time to change whether we may use your data to improve Claude.

If you turn off the model training setting, we will not use any new chats or coding sessions you have with Claude for future model training. We will also stop using your previously stored chats and coding sessions in future model training runs. However, your data will still be included in model training that has already started and in models that have already been trained.

Please note: If our safety classifiers flag your conversations, they may still be used to improve our internal trust and safety models, detect harmful content, enforce our policies, or advance our safety research.

Modifying Your Model Improvement Settings on Your Desktop or Browser:

To modify your model improvement settings on your computer:

  1. Select your name from your settings menu and click the drop-down button

  2. Select Settings, or navigate here

  3. Select Privacy, or navigate here

  4. Under Help Improve Claude, click the button to toggle the setting off or on

Modifying Your Model Improvement Settings on Your Mobile Device:

To modify your model improvement settings on your mobile device:

  1. Select your name from your settings menu

  2. Select Settings

  3. Select Privacy

  4. Under Help Improve Claude, tap the button to toggle the setting off or on

Learn more about how your personal data is used for model training here, and about how long it is retained here.
