How does Anthropic Interviewer collect and use my data?

This article is about Anthropic Interviewer, a research survey tool available on the Claude Free, Pro, and Max plans. Anthropic Interviewer is not currently available for our commercial products, such as Claude for Work and the Anthropic API.

Anthropic Interviewer is a tool, powered by Claude, that conducts detailed user research interviews automatically and at scale. Interview responses help us understand our users’ wants and needs, and they provide data for analyzing AI’s societal and economic impacts. Anthropic Interviewer was built to complement tools like our automated AI analysis tool, which analyzes patterns within conversations with Claude. You can learn more about Anthropic Interviewer here.

  • For interviews completed after March 23, 2026, learn more about the personal data that Anthropic Interviewer processes here.

  • For interviews completed in December 2025, learn more about the personal data that Anthropic Interviewer may have processed here.
