Export your organization's data

Organization data exports are only available to Team and Enterprise plan Primary Owners. Exports include your organization's conversation data and user data, and they list artifacts as links. Primary Owners and Owners can also let users export their own data. Learn more in the “Let users export their own data” section below.

If you're an individual Claude user on a Free, Pro, Max, or Ultra plan looking to export your data, see Export your Claude data.

Primary Owners of Team and Enterprise plans can export organization data from Organization settings > Data and privacy on the web app or Claude Desktop.

Important: Data exports don’t include the Word, Excel, PowerPoint, or PDF files that Claude creates. Users can download these files from the chat while they’re available. Enterprise organizations using the Compliance API may also be able to retrieve them. Exports also don’t include security center attestation data.

Follow these steps to export your organization's data:

  1. Click on your initials in the lower left corner of your account.

  2. Go to Organization settings > Data and privacy.

  3. Click on the "Export Data" button.

Once the export has been processed, you will receive a download link via email.

Important: Messages, files, and projects deleted from your account, either manually by individual users or via enterprise retention settings, will not be included in data exports initiated after the deletion.

Please note:

  • There may be a small delay while the export is generated.

  • The email will be sent to the address associated with your account.

  • You must be signed in to your account to download your data using this link.

  • The download link will expire 24 hours after it's created, and it may work only once, so download the file right away.

  • If your link expires or won't open, you can request a new one by repeating the export process.

If you're an Enterprise Primary Owner looking to export audit logs, see How to access audit logs.


Artifacts in your export

Note: We’re removing artifacts’ saved data from exports. Until this change reaches your organization, your export may still include that data.

Your export includes a list of artifacts with a link to each one. The list can also include details such as title, description, type, dates, view counts, and how many people each artifact is shared with.

The export also includes each shared artifact's Explore status and labels, what your organization features, and the hearts users gave, without the users' names. Claude profiles aren't included; each person's profile is in their own export.

The export doesn’t include artifacts' text, files, saved data, comments, or earlier versions. It also doesn’t include files uploaded to artifacts. The list doesn’t include deleted artifacts or legacy artifacts (made in a chat before September 16, 2026). The text of a legacy artifact is usually in its chat.
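
If you're comparing the list against your own records, the two exclusion rules (deleted and legacy) can be sketched in Python. This is a minimal sketch, not how Claude builds the export. The function name and its parameters are hypothetical and don't correspond to fields in the export, and it assumes a plain calendar date is precise enough for the cutoff.

```python
from datetime import date

# Artifacts made in a chat before this date count as legacy artifacts.
# Assumption: time zones are ignored when comparing against the cutoff.
LEGACY_CUTOFF = date(2026, 9, 16)


def expected_in_list(deleted: bool, made_in_chat: bool, created_on: date) -> bool:
    """Hypothetical check: should this artifact appear in the exported list?"""
    if deleted:
        # Deleted artifacts are left out of the list.
        return False
    # Legacy means both conditions hold: made in a chat, and before the cutoff.
    is_legacy = made_in_chat and created_on < LEGACY_CUTOFF
    return not is_legacy
```

For example, an artifact made in a chat on September 15, 2026 is legacy, so the check returns False and you would look for its text in the chat instead.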

To open a link, sign in with an active Claude account that has access to the artifact. A link won’t open if the artifact is no longer available. To keep your own copy, open the artifact, then export or download it, if that’s available. Learn more about viewing and exporting artifacts.

A large export may split the list across several ZIP files. Unzip each file into its own folder, because the parts may overwrite each other.
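
If you have many parts, a short script can do this for you. The following is a minimal sketch in Python, assuming you saved all the ZIP files from one export in a single folder. The function name and folder arguments are hypothetical, and the sketch makes no assumption about what the ZIP files are called or what they contain.

```python
import zipfile
from pathlib import Path


def extract_parts(download_dir, output_dir):
    """Hypothetical helper: unzip each part into its own subfolder."""
    folders = []
    # Assumption: download_dir holds only the ZIP files from one export.
    for zip_path in sorted(Path(download_dir).glob("*.zip")):
        # Name the subfolder after the ZIP file, without the extension.
        target = Path(output_dir) / zip_path.stem
        # Raises FileExistsError if the subfolder already exists,
        # so an earlier extraction is never overwritten.
        target.mkdir(parents=True)
        with zipfile.ZipFile(zip_path) as archive:
            archive.extractall(target)
        folders.append(target)
    return folders
```

For example, with hypothetical folder names, extract_parts("downloads", "export") creates one subfolder under "export" per ZIP file, so files that share a name across parts are all kept.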

Important: The list includes users’ private artifacts, but the links don’t give you access to them. You may not be able to open private artifacts that belong to current or former users.

Note: Links don’t open while artifacts are turned off or unavailable for your organization.


Let users export their own data

Owners and Primary Owners can let users in your organization export their own chats without exporting the whole organization.

To turn this on:

  1. In the “Data management” section, turn on “Allow members to export their own data.”

Once the setting is on, users export their data from Settings > Privacy in Claude on the web or Claude Desktop. Exports aren’t available in Claude for iOS or Claude for Android. Each export covers the user’s own chats and links to artifacts they own. It doesn’t include the contents of uploaded files. Learn more about exporting your Claude data.

Note: Primary Owners don’t see the personal "Export data" button, even when this setting is on. They export the whole organization’s data using the steps above.
