Supplemental Anthropic Interviewer Privacy Policy

Scope

This Supplemental Anthropic Interviewer Privacy Policy applies when you participate in Anthropic research studies, surveys, or interviews (for example, Anthropic Interviewer). It supplements, and should be read together with, the Anthropic Privacy Policy (the “Privacy Policy”). Where this Supplemental Privacy Policy addresses a matter, it applies in addition to the Privacy Policy for that matter.

Capitalized terms used but not defined here have the meanings given in the Privacy Policy.

Personal Data We Collect

Study Participation Data

If you participate in Anthropic research studies, surveys, or interviews, we collect:

  • the responses you provide;

  • any associated survey or study metadata;

  • associated account data; and

  • metadata about your participation (such as timestamps and session identifiers).

We refer to this collectively as “Study Participation Data”.

How We Use Study Participation Data

Study Participation Data may be used to conduct research and for product and model improvement. We may combine Study Participation Data with other data from your account for aggregated analysis. We may publish or otherwise make available aggregated, de-identified, or anonymized findings and responses from our research, including research into how our Services are used and AI safety research.

Study Participation Data may be disclosed to the categories of recipients set out in the Privacy Policy (see “How We Disclose Personal Data” / “Recipients”). In particular, to support open research and to inform public understanding of these issues, we may share Study Participation Data with select third parties, such as external researchers or journalists.

Legal Bases for Processing Study Participation Data

Purpose

Type of Data

Legal Basis

To provide, maintain and facilitate optional services and features that enhance platform functionality and user experience

Study Participation Data

Consent (where requested at the point of collection)

Legitimate interests

It is in our and our users’ legitimate interests to expand our product features and deliver additional services that enhance platform functionality and user experience.

To provide you with service updates, communications, and to promote our Services that may be of interest to you

Study Participation Data

Contract (where necessary to perform a contract with you)

Consent (where requested for a specific communication)

Legitimate interests

It is in our legitimate interests to promote our Services and to send direct marketing that may be of interest to you.

To improve the Services and conduct research (excluding model training)

Study Participation Data

Consent (where requested at the point of collection)

Scientific Research

Legitimate interests

It is in our legitimate interests and in the interest of Anthropic users to evaluate the use of the Services and adoption of new features to inform the development of future features and improve direction and development of the Services. Our research also benefits the AI industry and society: it investigates the safety, inner workings, and societal impact of AI models so that artificial intelligence has a positive impact on society as it becomes increasingly advanced and capable.

To improve the Services and conduct research (including model training)

Study Participation Data

Consent (where requested at the point of collection)

Scientific Research

Legitimate interests

It is in our legitimate interests and in the interest of Anthropic users to evaluate the use of the Services and adoption of new features to inform the development of future features and improve direction and development of the Services. Our research also benefits the AI industry and society: it investigates the safety, inner workings, and societal impact of AI models so that artificial intelligence has a positive impact on society as it becomes increasingly advanced and capable.

To prevent and investigate fraud, abuse, and violations of our Usage Policy, unlawful or criminal activity, unauthorised access to or use of personal data or Anthropic systems and networks, to protect our rights and the rights of others, to protect your safety or that of any other person, and to meet legal, governmental and institutional policy obligations

Study Participation Data

Legal obligation

Vital interests

Legitimate interests

It is in our legitimate interests to protect our business, employees and users from illegal activities, inappropriate behaviour or violations of terms that would be detrimental. We also have a duty to cooperate with authorities.

To investigate and resolve disputes

Study Participation Data

Legal obligation

Legitimate interests

It is in our legitimate interests to fully understand and make reasonable efforts to resolve customer complaints in order to improve user satisfaction. We also have a legal obligation in some cases.

To investigate and resolve security issues

Study Participation Data

Legal obligation

Legitimate interests

It is in our legitimate interests to protect user data and our systems from intrusion or compromise through monitoring and swift response. We also have a legal obligation to provide adequate security safeguards.

To enforce our Terms of Service and similar terms and agreements, including our Usage Policy.

Study Participation Data

Contract

Legitimate Interests

In certain circumstances outside of the performance of our contract with you, we may rely on legitimate interests. It is in our legitimate interests to enforce the rules and policies governing use of our services, to maintain intended functionality and value for users. We aim to provide a safe, useful platform.

7. Your Rights, Retention, International Transfers, and Contact7

For information on your rights and how to exercise them, how long we retain personal data, international data transfers, and how to contact us (including our Data Protection Officer), please see the corresponding sections of the Privacy Policy. To exercise your rights, you can submit a request by emailing us at [email protected].
