Anthropic Interviewer sessions completed on or after March 23, 2026

This article is about Anthropic Interviewer, a research survey tool running on Claude Free, Pro, and Max. Anthropic Interviewer is not currently available for our commercial products, such as Claude for Work and the Anthropic API.

If you completed an Anthropic Interviewer session on or after March 23, 2026, this article describes how we collect and use your responses. For sessions completed in December 2025, see this article.

When you participate in an Anthropic Interviewer session, we collect the responses you provide during the interview, any associated survey or study metadata, associated account data, and metadata about your participation (such as timestamps and session identifiers). We refer to this information collectively as “Study Participation Data”. You can learn more about how we handle this data in the Supplemental Anthropic Interviewer Privacy Policy.

We may publish and share aggregated or de-identified research summaries. We may also publish and share your de-identified responses, consistent with the choices you make during a session, where applicable. Your responses and account information may also be used for research and improvements.

In particular, to support open research and to inform public understanding of these issues, we may share Study Participation Data with select third parties, such as external researchers or journalists. Again, this sharing is consistent with the choices you make during a session, where applicable.

To better understand how the perspectives you share relate to the ways people use Claude, we may combine your interview responses with aggregated, privacy-preserving summaries of your Claude usage data. This analysis uses automated techniques that group related responses together. Additionally, if you participate in more than one Anthropic Interviewer study, we may analyze your responses from those studies together to understand how perspectives change over time.

We may email you to share published findings or insights from research interviews you've participated in.

Anthropic workers with a need to know will be able to access your Study Participation Data. Additionally, as with any conversation with Claude, Anthropic Interviewer sessions may be reviewed by our Trust and Safety team if flagged for review under our Usage Policy.
