Anthropic Interviewer sessions completed in December 2025

This article is about Anthropic Interviewer, a research survey tool that runs on Claude Free, Pro, and Max. Anthropic Interviewer is not currently available for our commercial products, such as Claude for Work and the Anthropic API.

If you completed an Anthropic Interviewer session in December 2025, this article describes how we collect and use your responses. For sessions completed after March 23, 2026, see this article.

For sessions completed in December 2025, we will use your survey responses to conduct research, improve our models and services, and publish our results, in accordance with how we use Feedback data. The contents of your interview will be stored in our secured back end for up to 5 years.

If you’ve enabled Memory, Claude may access information from your previous conversations during the interview. Your interview responses will not be added to your Memory or used to personalize future conversations with Claude.

If our product and research teams review your Anthropic Interviewer responses directly, the responses will be de-identified from your user ID (e.g., email address) during review. If we analyze responses in conjunction with identifiable account information, we will do so in an anonymized manner (for example, using aggregation or a similar privacy-preserving technique).

Only Anthropic personnel with a need to know will be able to access your data. As with any conversation with Claude, Anthropic Interviewer results may be reviewed by our Trust and Safety team if they are flagged for violating our Usage Policy. We may send you one follow-up email to share the published findings from each research interview you take part in.
