Privacy rights requests relating to Anthropic’s training data

This article is about our consumer products, such as Claude Free, Pro, and Max, including when accounts on those plans use Claude Code. For our commercial products, such as Claude for Work and the Anthropic API, see here.

This article explains how to make a privacy rights request about personal data that may be contained in the material we use to develop and train our AI models (for example, data we obtain from public websites). If you are a Claude user and want to know how to change your model improvement privacy settings, see here.

Large language models such as Claude are ‘trained’ on a variety of content, including text, images, and multimedia, so that they can learn the patterns and connections between words and content. When we gather this material, we are not looking for information about particular individuals, but some of it will incidentally contain personal data, such as names, contact information, and work or biographical details.

Under laws like the GDPR and UK GDPR, individuals have certain rights related to their personal data, such as the right to object to its processing or to request its erasure or correction. For more details, see our Non-User Privacy Policy.

If we incidentally collect personal data in our training data, we do not link it to a specific individual. Models do not store text the way a database does, and once trained, they do not have access to or pull from the original training data. As a result, when we respond to a rights request, there are limitations on our ability to identify information in our training data that relates to a specific individual.

We use techniques that can reduce the likelihood of Claude reproducing content from our training data. However, if you have a concern about your personal data being included in a response from Claude, you can contact us. To help us assess your request, please give us as much relevant detail as you can. This should include information such as your name, your email address, screenshots or details of the response that shows your personal data, the prompt used, or the URLs referenced. We’ll consider the specific circumstances of your request in accordance with local legal requirements.

Privacy rights are not absolute, and we may decline a request if we have a lawful reason for doing so, for example, if there is a public interest in the information staying available. If you feel we have not adequately addressed your request, you have the right to lodge a complaint with your local supervisory authority.
