Anthropic Interviewer sessions completed on or after September 29, 2026

This article is about Anthropic Interviewer, a research survey tool that runs on our consumer products such as Claude Free, Pro, and Max. Anthropic Interviewer is not currently available for our commercial products such as Claude for Work and the Anthropic API.

If you completed an Anthropic Interviewer session on or after September 29, 2026, this article describes how we collect and use your responses. For sessions completed at other times, see this article.

When you participate in an Anthropic Interviewer session, we collect the responses you provide during the interview, any associated survey or study metadata, associated account data, and metadata about your participation (such as timestamps and session identifiers). We refer to this information collectively as “Study Participation Data”. You can learn more about how we handle this data in the Privacy Policy.

Your responses and account information may also be used for research and improvements. We may publish and share aggregated or de-identified research summaries. We may also publish and share your de-identified responses, consistent with the choices you make during a session, where applicable.

In particular, to support open research and inform public understanding of these issues, we may share Study Participation Data with select third parties such as external researchers or journalists, again consistent with the choices you make during a session, where applicable.

We may also give you the option to make your interview publicly available. If you choose this option, we may publish your interview to support open research and public understanding of these issues. If we share or publish the interview externally, we will first de-link it from your Claude account information. We may decide not to share or publish an interview, for example if it does not meet our criteria. You can read more about these choices, including the risks of publishing your interview, in this blog post.

To better understand how the perspectives you share relate to the ways people use Claude, we may combine your interview responses with aggregated, privacy-preserving summaries of your Claude usage data. This analysis is done using automated techniques that group related responses together. Additionally, if you participate in more than one Anthropic Interviewer study, we may analyze your responses together to understand how perspectives change over time.

If you've enabled Memory, your interview responses may be added to your Memory or used to personalize future conversations with Claude, consistent with the choices you make during a session.

We may contact you about your transcript or to share published findings or insights from research interviews you've participated in.

Anthropic workers with a need to know will be able to access your Study Participation Data. Additionally, as with any conversation with Claude, Anthropic Interviewer sessions may be reviewed by our Trust and Safety team if flagged for review under our Usage Policy.

Depending on where you live, you may have rights in relation to your Study Participation Data, such as the right to access or delete it. You can learn more about these rights and how to exercise them in our Privacy Policy or by contacting us. If you request deletion, we will delete your transcript from our internal stores and, if you consented to public release, from our public repository. Please note that, if you consented to public release, we cannot guarantee that this deletes all copies of your transcript. For example, other people may have accessed and copied your transcript between the time it was publicly released and the time it was removed from the public repository.
