How do I view and sign your Data Processing Addendum (DPA)?

Updated yesterday

This article covers our commercial products (e.g., Claude for Work, Claude API). For our consumer products (e.g., Claude Free, Claude Pro), see here.

Anthropic’s DPA with Standard Contractual Clauses (SCCs) is automatically incorporated into our Commercial Terms of Service and can be viewed here. When you accept Anthropic’s Commercial Terms of Service, you also accept our DPA.

Important note for third-party platform users: If you access Claude via a third-party platform or service provider, that use of Claude is governed by the third party's terms of service.
