Deleting commercial Anthropic accounts

Updated over a month ago

This article explains how to request deletion of individual and organization-level accounts, and what happens to projects and chats when a member is removed from your Team or Enterprise plan organization.

This article is about our commercial products, such as Claude for Work and the Anthropic API. For our consumer products, such as Claude Free, Pro, and Max (including when accounts on those plans use Claude Code), see here.

Deleting individual accounts within an organization

If you are a Claude for Work, Claude for Enterprise, or Console user, contact your account’s Primary Owner, Owner, or account manager to have your account deleted.

Deleting organization-level accounts

For help deleting your organization’s Claude for Work (Team and Enterprise plans) or API account, please reach out to our Support team. Note that organization-level account deletion requests must be made by your account’s Primary Owner.

Will a user’s projects still be accessible after removing them?

Once a user is removed from your Team or Enterprise organization, whether remaining members can access that user’s projects depends on each project’s visibility settings.

Private projects

If the project’s visibility was set to private, other members of the organization will not be able to access it once the team member has been removed from the account. To pass on work in a private project, the team member will need to change the project’s permissions before being removed, either by allowing everyone in the organization to edit it or by inviting specific users and granting them "Can edit" permissions.

Shared projects

If the removed team member shared their project with the entire organization, it will appear under the "Team" tab, where remaining members can view or edit it, depending on their permissions. If they shared the project with specific users only, it will appear under the "Shared with me" tab for those users after the member is removed from the organization.

Will a user’s chats still be accessible after removing them?

When a user is removed from your Team or Enterprise organization, remaining members will no longer be able to access that user’s chats, including chat snapshots shared with the organization. After the user who created a chat is removed, remaining members will see this message when they try to open its shared URL: "Conversation not found. The requested conversation either doesn't exist or you don't have permission to access it."

Note that the removed user’s data will still be included in any data exports run by your organization’s Primary Owner. For Enterprise organizations specifically, the removed user’s data will still be subject to any configured custom data retention settings.

What happens if a member is re-added to an organization?

If a team member is removed and later added back to the same organization using the same email address:

  • Previous chats will be restored

  • Previous projects (including private projects they created) and their associated chats will not be restored

The Primary Owner can still export the member's project data and chats (subject to any custom data retention settings), but there's no way to restore or transfer these previous projects or their associated chats to the user's account when they're added back with the same email address.

To learn more about Anthropic’s data retention periods, see here.
