How long do you store my organization’s data?

This article covers our commercial products, such as Claude for Work and the Anthropic API. For our consumer products, such as Claude Free, Pro, and Max (including when accounts on those plans use Claude Code), see here.

Standard Retention Timeframe

For Anthropic API users, we automatically delete inputs and outputs on our backend within 30 days of receipt or generation, except:

  • When you use a service with longer retention under your control (e.g. the Files API)

  • When you and we have agreed otherwise (e.g. a zero data retention agreement)

  • When we need to retain them for longer to enforce our Usage Policy (UP)

  • When we need to retain them for longer to comply with the law

If you use our other commercial products that allow you to save and continue conversations with Claude (e.g. Claude for Work, Claude for Enterprise, or Anthropic Console), we retain your chats and coding sessions in the product to give you a consistent experience.

You control your conversations and can delete your chats from your dashboard at any time. When you delete a conversation, it is:

  • Removed from your chat history immediately

  • Deleted from our backend storage systems within 30 days

Incognito chats are automatically deleted within 30 days unless flagged as a Usage Policy violation. Learn more about Incognito chats for your organization.

Usage Policy Violations

If our trust and safety classifiers flag your chat as violating our Usage Policy, we retain inputs and outputs for up to 2 years and trust and safety classification scores for up to 7 years.

Feedback Data

When you provide feedback to us (e.g. by using our thumbs up/down button or sending a bug report), we retain data associated with that submission for 5 years. Learn more.

In all cases, we may retain your chats or sessions as required by law or as necessary to combat violations of our Usage Policy. If permitted in your contract with us, we may anonymize your organization’s data for research or statistical purposes, in which case we may retain this information for longer.

For more information about our privacy practices, please see our Trust Center and Data Processing Addendum.
