Is my data used for model training?

Updated today

This article is about our commercial products, such as Claude for Work and the Anthropic API. For our consumer products, such as Claude Free, Pro, and Max (including when accounts on those plans use Claude Code), see here.

By default, we will not use your inputs or outputs from our commercial products (e.g. Claude for Work, the Anthropic API, Claude Gov) to train our models.

If you explicitly report feedback or bugs to us (e.g. via our thumbs up/down feedback button), or otherwise choose to allow us to use your data, then we may use your chats and coding sessions to train our models.

To learn more about your use of an Anthropic commercial offering, or to find out how to contact us about a privacy-related topic, see our Trust Center and Commercial Terms.

Feedback

When you give us feedback via our thumbs up/down button, we will store the entire related conversation, including any content, custom styles, conversation preferences, or model settings, in our secured back-end for up to 5 years. Feedback data does not include raw content from connectors (e.g. Google Drive), including remote and local MCP servers, though that content may be included if it’s copied directly into your conversation with Claude.

We de-link your feedback from your user and customer IDs before it’s used by Anthropic. We may use your feedback to analyze the effectiveness of our services, conduct research, study user behavior, and train our AI models as permitted under applicable laws. We do not combine your feedback with your other conversations with Claude.

[Screenshot: an example of what you’ll see when using the thumbs up/down button to provide a feedback report from claude.ai]

Disabling Feedback

As a Primary Owner or Owner of a Team or Enterprise plan, you can prevent members of your organization from submitting feedback to Anthropic via the thumbs up/down button. To do so, use the Rate chats setting under Organization settings > Data and Privacy.

To disable feedback in the Workbench, navigate to Settings > Privacy (only available to Org Admins).
