Can you delete data that I sent via API?

This article is about our commercial products, such as Claude for Work and the Anthropic API. For our consumer products, such as Claude Free, Pro, and Max (including when accounts on those plans use Claude Code), see here.

Deleting and Renaming Individual Conversations

For paid API customers, we do not support ad hoc deletion of data sent via the API. See here for more information on our data retention practices. We do not use API data for training unless you have an agreement with us that states otherwise.
