Can you delete data sent via Claude?

Updated over a month ago

This article is about our consumer products, such as Claude Free, Pro, and Max, including when accounts on those plans use Claude Code. For our commercial products, such as Claude for Work and the Anthropic API, see here.

If you use our consumer offerings (e.g., free Claude.ai or the Claude Pro plan), your prompts and conversations remain available in your dashboard so that you can view your conversation history. You can delete your conversations yourself. A deleted conversation is removed from your conversation history immediately and is automatically deleted from our backend within 30 days. Learn more here.

Note that we also retain data in our backend systems for the amount of time specified in our Privacy Policy, unless a different retention period is required to enforce our Usage Policy, address Terms of Service or policy violations, or comply with the law. Learn more about our retention periods by visiting our Privacy Center.

For more information on data retention and deletion, see our Trust Center and Privacy Policy.
