Where are your servers located? Do you host your models on EU servers?

This article is about our commercial products, such as Claude Enterprise and the Anthropic API. For our consumer products, such as Claude Free, Pro, and Max (including when accounts on those plans use Claude Code), see here.

Anthropic utilizes multiple cloud service providers to process customer data, as documented in our Subprocessor list. By default, we may route customer traffic to select countries in the US, Europe, Asia and Australia, unless otherwise agreed upon or at your instructions. Learn more about selecting your traffic routing location for Claude Developer Platform users here, and more about selecting your traffic routing location for Enterprise Plan users on usage-based billing here. Note that data is stored in the US. We may also process data for internal processes (such as safety-related review, product support, or incident response) in countries where we or our affiliates operate.

To receive proactive updates about where we or our Subprocessors operate, please subscribe to our Trust Center News Feed.
