I think a user is infringing my copyright. How do I report it?

If you believe someone using Claude is infringing your copyright, you can send us notice of the alleged infringement. We'll take appropriate action under the U.S. Digital Millennium Copyright Act (DMCA) or applicable local copyright laws, as well as the EU Digital Services Act. That action may include restricting or terminating the accounts of repeat infringers in appropriate circumstances. You can submit a notice through this form or by mail to the address below:

Anthropic PBC

548 Market Street

PMB 90375

San Francisco, CA 94104-5401

Attn: Legal / Copyright Agent

Phone: (415) 326-6303

Written claims concerning copyright infringement must contain the following information:

  • A physical or electronic signature of the person authorized to act on behalf of the owner of the copyright interest;

  • A description of the copyrighted work that you allege has been infringed;

  • A description of where the material that you allege is infringing is located on the platform;

  • Your contact information, such as your address, telephone number, and e-mail address;

  • A statement by you that you have a good-faith belief that the disputed use is not authorized by the copyright owner, its agent, or the law; and

  • A statement by you, made under penalty of perjury, that the above information in your notice is accurate and that you are the copyright owner or authorized to act on the copyright owner’s behalf.

After you file

Where possible, we'll confirm we received your notice, review it, and tell you our decision. If we act on your report, we notify the affected user, where we can identify them, and give them the reasons for our action. We may also tell them the name of the rightsholder and the work you identified.

How to appeal

If we took action on your content or account as a result of a copyright report, you can submit an appeal or, where available, a counter-notification. The communications you received about the action include instructions on how to do so. If you are unsure whether to appeal or submit a counter-notification, you may want to consult a lawyer.

If you filed a report and disagree with our decision, the decision notice we sent you explains the review options available to you.

If you are a rightsholder with concerns under the EU AI Act Code of Practice, see the Code of Practice complaints form on our EU point of contact page.