This article is about our commercial products, such as Claude for Work and the Anthropic API. For our consumer products, such as Claude Free, Pro, Max, and Ultra, including when accounts on those plans use Claude Code, see here.
For Claude Enterprise features to be covered under a Business Associate Agreement (BAA), the Primary Owner of the organization must activate HIPAA compliance in the HIPAA-ready Claude Enterprise organization settings under “Data and privacy” and accept Anthropic's BAA. Standard Claude Enterprise plans do not include BAA coverage without action from a Primary Owner. For Claude Code (local mode) and Claude Cowork (local mode) to be covered, the Primary Owner must also apply the HIPAA configuration to both products. See Unified Claude Coverage for HIPAA customers.
Anthropic provides a BAA covering our HIPAA-ready services, such as use of our first-party API, Claude in Microsoft Foundry, or Enterprise plans. Claude Enterprise Primary Owners can accept the BAA directly when activating HIPAA compliance in the organization settings under “Data and privacy.”
Important: To use the first-party (1P) API with protected health information (PHI), your organization’s Primary Owner must sign a BAA and then ask your Anthropic contact or our Sales team to turn this on.
The BAA covers only the single organization that accepted it. It excludes features such as Claude Console and Cowork in the cloud, as well as features currently in beta, such as Claude in Office, Claude Design, Claude Slides, and Claude Docs. As part of the BAA, customers of Anthropic’s HIPAA-ready services are subject to certain configuration requirements and to limits on which features and integrations are available.
Not all API features are covered. See the Implementation Guide for the full list of eligible and non-eligible features.
Important: Covered Models require 30-day data retention and aren't available with zero data retention (ZDR) enabled unless Anthropic has expressly authorized it for your organization. With the HIPAA configuration applied to Claude Code (local mode) and Claude Cowork (local mode) on a HIPAA-ready Enterprise plan, members can use Covered Models in both products under the BAA. Claude Code can't use Covered Models while your organization has ZDR for Claude Code, unless Anthropic has expressly authorized it for your organization.
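The rule for Covered Models can be read as a short check. This is a minimal sketch, assuming a HIPAA-ready Enterprise plan. The function name, parameter names, and product labels are hypothetical, and any case the paragraph above doesn't state is treated as not allowed.

```python
def covered_model_allowed(
    product: str,
    hipaa_config_applied: bool,
    zdr_for_claude_code: bool,
    anthropic_authorized: bool = False,
) -> bool:
    """Hypothetical helper: can members use a Covered Model under the BAA?"""
    # Hypothetical labels for the two local mode products.
    if product not in {"claude_code_local", "cowork_local"}:
        return False
    # Assumption: without the HIPAA configuration, default to "not allowed".
    if not hipaa_config_applied:
        return False
    # ZDR for Claude Code blocks Covered Models in Claude Code,
    # unless Anthropic has expressly authorized it for the organization.
    if product == "claude_code_local" and zdr_for_claude_code:
        return anthropic_authorized
    return True


print(covered_model_allowed("claude_code_local", True, True))  # False
```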
Below is a breakdown of what’s covered under the BAA, by feature and product surface. This article covers:
Claude Enterprise features
Claude Code and Claude Cowork features
API features
Messages API features
Product BAA coverage by surface
See Manage local session data for what Claude Code stores on a member's computer and how to delete it. For Cowork, see Manage Cowork data on each computer.
What’s covered under Anthropic’s BAA
Claude Enterprise features
Claude Enterprise Feature | Availability |
Chat | ✅ Covered as Eligible Services under Anthropic BAA* |
Projects (in chat) | ✅ Covered as Eligible Services under Anthropic BAA* ⚠️ Applies to projects in chat only. Does not include projects in other products, which are not covered, even if accessible in your organization. |
Artifacts (in chat) | ✅ Covered as Eligible Services under Anthropic BAA* ⚠️ Applies to artifacts in chat only. Does not include published artifact pages or artifacts in Cowork (local mode) or Code (local mode), which are not covered, even if accessible in your organization. |
File creation & code execution | ✅ Covered as Eligible Services under Anthropic BAA* ⚠️ Excluding network access and use of external websites |
Voice | ✅ Covered as Eligible Services under Anthropic BAA* |
Web Search | ✅ Covered as Eligible Services under Anthropic BAA* |
Research | ✅ Covered as Eligible Services under Anthropic BAA* |
Skills | ⚠️ Available to use but not covered under Anthropic's BAA. Administrators who enable this feature are responsible for ensuring their workforce uses it in compliance with applicable legal obligations. Off by default in organizations that have enabled HIPAA. An Owner can turn on Skills in Organization settings > Plugins & skills, in the "Policy" tab. The "Skills and plugins" table in this article lists each kind of skill. |
MCPs / Connectors | ⚠️ Available to use but sending data to 3rd parties via this feature isn’t covered under Anthropic’s BAA. Administrators who enable these features are responsible for ensuring their workforce uses them in compliance with applicable legal obligations. |
Enterprise Search / “Ask Your Org” | ⚠️ Available to use but sending data to 3rd parties via this feature isn’t covered under Anthropic’s BAA. Administrators who enable this feature are responsible for ensuring their workforce uses it in compliance with applicable legal obligations. |
Claude in Chrome | ⚠️ Available to use but sending data to 3rd parties via this feature isn’t covered under Anthropic’s BAA. Administrators who enable this feature are responsible for ensuring their workforce uses it in compliance with applicable legal obligations. Off by default in organizations that have enabled HIPAA. An Owner can turn on Claude in Chrome in Organization settings > Claude in Chrome. |
Cowork in Claude Desktop | ✅ Covered as Eligible Services under Anthropic BAA*, with the HIPAA configuration applied to Claude Code (local mode) and Cowork (local mode) ⚠️ Without that configuration, available to use but not covered under Anthropic's BAA |
Cowork in the cloud | ⚠️ Available to use but not covered under Anthropic's BAA ❌ Not available with the HIPAA configuration applied to Claude Code (local mode) and Cowork (local mode) |
Dispatch | ⚠️ Available to use but not covered under Anthropic's BAA ❌ Not available with the HIPAA configuration applied to Claude Code (local mode) and Cowork (local mode) |
Claude for Microsoft 365 | ⚠️ Available to use, but some features are in beta and aren’t covered under Anthropic’s BAA. Administrators who enable this feature are responsible for ensuring their workforce uses it in compliance with applicable legal obligations. |
Claude Design [beta] | ❌ Not available yet for HIPAA-ready organizations |
Claude Slides [beta] | ❌ Not available yet for HIPAA-ready organizations |
Claude Docs [beta] | ❌ Not available yet for HIPAA-ready organizations |
*Covered under versions of the BAA accepted after 12/2/25
Claude Code and Claude Cowork features
Use these tables to check whether you can use a Claude Code or Cowork feature to process protected health information (PHI).
The tables apply to a Claude Enterprise organization that has the HIPAA configuration applied. The HIPAA configuration is an organization setting that brings Claude Code (local mode) and Cowork (local mode) under your Business Associate Agreement (BAA) with Anthropic. "Local mode" means a session that runs on a member's own computer, in one of these places:
Claude Code in the terminal
Claude Code in the Code tab of Claude Desktop
Cowork in Claude Desktop
Note:
If your organization hasn't applied the configuration, see Coverage without the HIPAA configuration.
If you want to apply the configuration, see Unified Claude Coverage for HIPAA customers.
If you need the contractual list of Eligible Services, see the Implementation Guide for HIPAA Entities on the Anthropic Trust Center.
Each table has two columns for every feature. "Availability" says whether members can use the feature. "Coverage under your BAA" says whether your BAA covers it. Check both, because a feature can be available and still not be covered.
Important: Process PHI only with a feature marked ✅ Covered.
Availability and coverage values
Some cells in the "Availability" column add a condition, or name the settings page where an Owner of your organization turns the feature on. Every cell starts with one of these values:
Available: Members can use the feature without any action from an Owner. A feature inside Cowork or the Code tab becomes available after an Owner turns on Cowork or the Code tab.
Off until an Owner turns it on: The feature is off by default. An Owner can turn it on in Organization settings.
Not available: The feature is off, and no setting turns it on.
Every cell in the "Coverage under your BAA" column starts with one of these values:
✅ Covered: Your BAA covers the feature, so members can use it to process PHI. Covered means only that your BAA applies. Whether to allow a feature, such as bypass permissions mode, is your organization's decision.
⚠️ Not covered: Members can use the feature, right away or after an Owner turns it on, but your BAA doesn't cover it. Keep PHI out of it.
❌ Not available: The feature isn't available while the HIPAA configuration is applied, so the question of coverage doesn't come up.
Some features that aren't covered are available without any action from an Owner, such as the VS Code and JetBrains extensions and local MCP servers. If you're an Owner, tell members to keep PHI out of every feature marked both Available and Not covered in the tables below.
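One way to build that list for members is to record both columns for each feature and filter on them. This is a minimal sketch: the class and function names are hypothetical, and the sample rows are a small subset of this article's tables with their conditions left out.

```python
from dataclasses import dataclass
from enum import Enum


class Availability(Enum):
    AVAILABLE = "Available"
    OFF_UNTIL_OWNER = "Off until an Owner turns it on"
    NOT_AVAILABLE = "Not available"


class Coverage(Enum):
    COVERED = "Covered"
    NOT_COVERED = "Not covered"
    NOT_AVAILABLE = "Not available"


@dataclass(frozen=True)
class Feature:
    """Hypothetical record for one table row."""
    name: str
    availability: Availability
    coverage: Coverage


def keep_phi_out_list(features: list[Feature]) -> list[str]:
    """Names of features that are usable right away but not covered."""
    return [
        f.name
        for f in features
        if f.availability is Availability.AVAILABLE
        and f.coverage is Coverage.NOT_COVERED
    ]


# A few sample rows, simplified to their leading values.
FEATURES = [
    Feature("Claude Code in the terminal", Availability.AVAILABLE, Coverage.COVERED),
    Feature("VS Code and JetBrains extensions", Availability.AVAILABLE, Coverage.NOT_COVERED),
    Feature("Local MCP servers", Availability.AVAILABLE, Coverage.NOT_COVERED),
    Feature("Claude in Chrome", Availability.OFF_UNTIL_OWNER, Coverage.NOT_COVERED),
    Feature("Web fetch", Availability.NOT_AVAILABLE, Coverage.NOT_AVAILABLE),
]

print(keep_phi_out_list(FEATURES))
# ['VS Code and JetBrains extensions', 'Local MCP servers']
```

Claude in Chrome stays off this list only because it's off by default. Once an Owner turns it on, members need the same warning.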
Where members run Claude Code and Cowork
The table lists the three places that count as local mode, and the other ways members can run Claude Code.
Feature | Availability | Coverage under your BAA |
Claude Code in the terminal | Available to members whose seat includes Claude Code | ✅ Covered, when members sign in with their Claude Enterprise account and Claude Code connects directly to Anthropic, not through a cloud provider or gateway |
Claude Code in the Code tab of Claude Desktop | Off until an Owner turns on Desktop in Organization settings > Claude Code | ✅ Covered |
Cowork in Claude Desktop | Off until an Owner turns it on in Organization settings > Cowork | ✅ Covered |
Claude Code extensions for VS Code and JetBrains | Available. These sessions get the HIPAA configuration | ⚠️ Not covered. The extensions run on a member's computer, but Claude Code (local mode) includes only the terminal and the Code tab |
Claude Code through Amazon Bedrock, Google Cloud's Agent Platform, or Microsoft Foundry | Available. These sessions run without the HIPAA configuration | ⚠️ Not covered. Claude Code (local mode) is covered only when Claude Code connects directly to Anthropic, not through a cloud provider or gateway |
Claude Code through an LLM gateway or a custom base URL | Available. These sessions run without the HIPAA configuration | ⚠️ Not covered |
Claude Code with a Claude Console API key, when the Claude Console organization has zero data retention (ZDR) enabled | Available. These sessions run without the HIPAA configuration | ✅ Covered through ZDR, not through the HIPAA configuration |
Claude Code with a Claude Console API key, when the Claude Console organization doesn't have ZDR enabled | Available. These sessions run without the HIPAA configuration | ⚠️ Not covered |
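The Claude Code rows in this table depend on three things: where the session runs, how it reaches the model, and how the member signs in. The sketch below restates them as one check, assuming the HIPAA configuration is applied. All names and string labels are hypothetical. The table doesn't say what happens when an IDE extension uses a Console API key with ZDR, so the sketch assumes the stricter reading and treats it as not covered.

```python
def claude_code_session_covered(
    surface: str, route: str, sign_in: str, console_zdr: bool = False
) -> bool:
    """Hypothetical helper: is this Claude Code session covered by the BAA?"""
    # Only the terminal and the Code tab count; IDE extensions don't.
    # Assumption: this check also applies to Console API key sessions.
    if surface not in {"terminal", "code_tab"}:
        return False
    # Cloud providers, LLM gateways, and custom base URLs aren't covered.
    if route != "direct_to_anthropic":
        return False
    # A Console API key is covered only through ZDR on the Console organization.
    if sign_in == "console_api_key":
        return console_zdr
    # The remaining covered case is a Claude Enterprise sign-in.
    return sign_in == "claude_enterprise"


print(claude_code_session_covered("terminal", "gateway", "claude_enterprise"))  # False
```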
Cloud and remote features
The table lists the features that run a session in the cloud or control a session remotely. None of them are available while the HIPAA configuration is applied.
Feature | Availability | Coverage under your BAA |
Claude Code cloud sessions, whether started from Claude Code on the web, Claude Desktop, or | Not available | ❌ Not available |
Claude Code in the Claude mobile app | Not available | ❌ Not available |
Cowork in the cloud, which members start on the web or in the Claude mobile app | Not available | ❌ Not available |
Claude Code Remote Control, which continues a local session from a phone or browser | Not available | ❌ Not available |
Computer access, which lets sessions and scheduled tasks that run in the cloud use a linked computer's files, apps, and browser | Not available | ❌ Not available |
Dispatch, the Cowork agent that runs tasks in the background | Not available | ❌ Not available |
Scheduled tasks that run in the cloud | Not available | ❌ Not available |
Claude Code Review, which reviews GitHub pull requests | Not available | ❌ Not available |
Claude Security, the managed service that monitors repositories | Not available | ❌ Not available |
Self-hosted environments, which run cloud sessions on your own infrastructure | Not available | ❌ Not available |
Session sharing links | Not available | ❌ Not available |
Tools, models, and memory in a session
The table lists what Claude and members can use inside a Claude Code (local mode) or Cowork (local mode) session.
Feature | Availability | Coverage under your BAA |
Web search | Available in Claude Code. In Cowork, off until an Owner turns on Web search in Organization settings > Capabilities | ✅ Covered |
Web fetch, where Claude retrieves a URL | Not available | ❌ Not available |
Computer use, where Claude controls the screen | Not available | ❌ Not available |
Built-in browser in Cowork and the Code tab | Not available. The Code tab's Preview pane still opens local development servers | ❌ Not available |
Screenshot capture into Cowork | Not available | ❌ Not available |
Developer mode in Claude Desktop | Not available | ❌ Not available |
Covered Models, such as Claude Fable 5. These are the models that need 30-day data retention | Available. Not available in Claude Code while your organization has zero data retention (ZDR) for Claude Code, unless Anthropic has expressly authorized it for your organization | ✅ Covered |
Voice dictation, transcription, voice mode, and read-aloud | Available | ✅ Covered |
Fast mode in Claude Code, in research preview | Off until an Owner turns it on in Organization settings > Claude Code. Applying the configuration doesn't change this setting | ⚠️ Not covered |
Dynamic workflows, which run many subagents from a script | Off until an Owner turns it on in Organization settings > Claude Code | ✅ Covered |
Scheduled tasks in Cowork and the Code tab, which run on the member's computer | Available | ✅ Covered |
Auto memory in Claude Code, and project memory in Cowork | Available. Memory stays on the member's computer until someone deletes it, and it isn't synced to the member's account | ✅ Covered |
Permission modes
The table lists the modes that let Claude act with fewer approvals from the member.
Feature | Availability | Coverage under your BAA |
"Automatically approve" mode in Cowork | Off until an Owner turns it on in Organization settings > Capabilities | ✅ Covered |
Bypass permissions mode in the terminal and the Code tab | Available, unless managed settings turn it off | ✅ Covered |
"Skip all approvals" mode in Cowork | Not available | ❌ Not available |
Connectors, MCP servers, and desktop extensions
The table lists the features that connect Claude to other tools. Your BAA doesn't cover any of them, even after an Owner turns them on.
Feature | Availability | Coverage under your BAA |
Connectors, including Google Drive, Gmail, Google Calendar, and custom connectors | Off until an Owner turns each one on in Organization settings > Connectors | ⚠️ Not covered |
The built-in GitHub integration | Off until an Owner turns it on in Organization settings > Connectors | ⚠️ Not covered |
Local MCP servers, which a member configures on their own computer | Available, unless managed settings or the Claude Desktop policy turn them off | ⚠️ Not covered |
Desktop extensions | Off until an Owner adds each one to the Desktop extension allowlist in Organization settings > Connectors | ⚠️ Not covered |
Claude in Chrome | Off until an Owner turns it on in Organization settings > Claude in Chrome | ⚠️ Not covered |
Claude's suggestions of connectors to add | Not available | ❌ Not available |
Claude's suggestions of skills and plugins | Off until an Owner turns on Skills | ⚠️ Not covered |
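Local MCP servers, like bypass permissions mode, stay available unless managed settings turn them off. As a minimal sketch, the code below adds both restrictions to an existing Claude Code managed settings object. The helper name is hypothetical. The keys `allowedMcpServers` and `permissions.disableBypassPermissionsMode` aren't named in this article and are assumptions, so confirm them against the current Claude Code settings documentation.

```python
import copy
import json


def restrict_local_features(settings: dict) -> dict:
    """Hypothetical helper: return a stricter copy of managed settings."""
    updated = copy.deepcopy(settings)
    # Assumed key: an empty allowlist permits no member-configured MCP servers.
    updated["allowedMcpServers"] = []
    # Assumed key: turns off bypass permissions mode, keeping other permission rules.
    updated.setdefault("permissions", {})["disableBypassPermissionsMode"] = "disable"
    return updated


print(json.dumps(restrict_local_features({}), indent=2))
```

This sketch covers only Claude Code's managed settings. The Claude Desktop policy is configured separately.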
Skills and plugins
The table lists each kind of skill and plugin. Several rows depend on one setting named Skills, which an Owner turns on or off in Organization settings > Plugins & skills, in the "Policy" tab.
Skill and plugin security scanning isn't available while the HIPAA configuration is applied. Review each skill and plugin before you provide it to members.
Feature | Availability | Coverage under your BAA |
Skills that ship with Claude Code | Off until an Owner turns on Skills | ⚠️ Not covered |
Skills in a member's Claude account, uploaded by the member or provided by the organization | Off until an Owner turns on Skills | ⚠️ Not covered |
Organization plugin marketplace | Off until an Owner turns on Skills | ⚠️ Not covered |
Skills and plugins stored on the member's computer | Available in the terminal and the Code tab, unless managed settings turn them off. In Cowork, off until an Owner turns on Skills | ⚠️ Not covered |
Creating skills in Claude and Cowork | Off until an Owner turns on Skills and User-created skills in the "Policy" tab | ⚠️ Not covered |
Skill sharing with one member or the whole organization | Off until an Owner turns on skill sharing in the "Policy" tab | ⚠️ Not covered |
Skill sharing with a group | Off until an Owner turns on Share with groups in the "Policy" tab | ⚠️ Not covered |
Record a skill in Cowork, where Claude watches the screen | Not available | ❌ Not available |
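Because one setting can unlock several rows, it may help to list what a change would make available before an Owner saves it. This is a minimal sketch with hypothetical names for the settings and features. It leaves out skills stored on the member's computer, whose availability depends on the product.

```python
# Hypothetical labels; each feature maps to the "Policy" tab settings it needs.
REQUIRED_SETTINGS = {
    "bundled_skills": {"skills"},
    "account_skills": {"skills"},
    "org_plugin_marketplace": {"skills"},
    "create_skills": {"skills", "user_created_skills"},
    "share_with_member_or_org": {"skill_sharing"},
    "share_with_group": {"skill_sharing", "share_with_groups"},
}


def unlocked_features(enabled: set[str]) -> list[str]:
    """Features whose required settings are all turned on."""
    return sorted(
        name for name, required in REQUIRED_SETTINGS.items() if required <= enabled
    )


print(unlocked_features({"skills"}))
# ['account_skills', 'bundled_skills', 'org_plugin_marketplace']
```

Every feature this returns is marked Not covered, so members need to keep PHI out of all of them.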
Other Claude products
The table lists Claude products other than Claude Code and Cowork. Your BAA doesn't cover any of them.
Feature | Availability | Coverage under your BAA |
Claude Tag, which works in Slack | Not available | ❌ Not available |
Claude Design (claude.ai/design) | Off until an Owner turns it on in Organization settings | ⚠️ Not covered |
Claude Science, in beta | Off until an Owner turns it on in Organization settings | ⚠️ Not covered |
Export, sharing, and feedback
The table lists features that send session content out of Claude Code or Cowork. None of them are available while the HIPAA configuration is applied. OpenTelemetry export stays available (see Monitoring and audit).
Feature | Availability | Coverage under your BAA |
Publishing and sharing artifacts, including public links | Not available | ❌ Not available |
Session transcript export from Claude Desktop | Not available | ❌ Not available |
Uploading files from a Claude Code session to a member's Claude account | Not available | ❌ Not available |
Feedback, bug reports, ratings, and surveys | Not available | ❌ Not available |
Crash and error reports to third-party tools | Not available | ❌ Not available |
Monitoring and audit
The table lists the ways your organization can review sessions and usage.
Feature | Availability | Coverage under your BAA |
Claude Code (local mode) and Cowork (local mode) sessions in the Compliance API | Available when the Compliance API is turned on for your organization. Sessions are readable for up to 30 days. Claude Code sessions aren't captured while your organization has ZDR for Claude Code | ✅ Covered |
OpenTelemetry export to your own monitoring tools | Available. By default, Cowork events include session content. See Content capture for how to leave it out | ⚠️ Not covered. The data you export is your organization's responsibility |
Claude Code usage analytics | Not available | ❌ Not available |
Usage reports in the terminal: /usage, /stats, and /insights | Available | ✅ Covered |
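Since exported OpenTelemetry data is your organization's responsibility, you might also filter events on your side before storing them. The sketch below keeps only attributes on an allowlist. The attribute names come from Cowork's `api_error` event, and this filter doesn't replace turning off content capture at the source.

```python
# Attribute names from Cowork's api_error event; add the others you want to keep.
ALLOWED_ATTRIBUTES = frozenset({"model", "event.timestamp", "duration_ms"})


def drop_unlisted_attributes(event: dict) -> dict:
    """Return a copy of the event that has only allowlisted attributes."""
    return {key: value for key, value in event.items() if key in ALLOWED_ATTRIBUTES}


sample = {"model": "claude-opus-5-6", "duration_ms": 120, "error": "error message"}
print(drop_unlisted_attributes(sample))
# {'model': 'claude-opus-5-6', 'duration_ms': 120}
```

An allowlist drops any new attribute by default, whereas a blocklist would let it through until someone noticed.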
Coverage without the HIPAA configuration
The table shows what your BAA covers in an organization that has enabled HIPAA but hasn't applied the HIPAA configuration. Members can still use Claude Code and Cowork in that organization where an Owner has them turned on.
Product | Coverage under your BAA |
Claude Code in the terminal and in the Code tab of Claude Desktop, with ZDR for Claude Code | ✅ Covered through ZDR. ZDR is available for qualified accounts only |
Claude Code, without ZDR for Claude Code | ⚠️ Not covered |
Cowork | ⚠️ Not covered |
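Claude Code can be covered through either the HIPAA configuration or ZDR, while Cowork can be covered only through the configuration. A minimal sketch of that difference follows, assuming an organization that has enabled HIPAA and members who sign in with Claude Enterprise and connect directly to Anthropic. The function name and product labels are hypothetical.

```python
from typing import Optional


def coverage_path(
    product: str, hipaa_config_applied: bool, zdr_for_claude_code: bool
) -> Optional[str]:
    """Hypothetical helper: name the route to BAA coverage, or None."""
    claude_code_local = product in {"terminal", "code_tab"}
    # The configuration covers both local mode products.
    if hipaa_config_applied and (claude_code_local or product == "cowork_desktop"):
        return "HIPAA configuration"
    # ZDR (qualified accounts only) applies to Claude Code, not to Cowork.
    if zdr_for_claude_code and claude_code_local:
        return "ZDR"
    return None


print(coverage_path("cowork_desktop", False, True))  # None
```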
API features (on a HIPAA-ready API organization)
API Feature (on a HIPAA-ready API organization) | Availability |
Messages API | See table below |
Token Counting API | ✅ Covered as Eligible Services under Anthropic BAA* |
Models API | ✅ Covered as Eligible Services under Anthropic BAA* |
Org Management API | ✅ Covered as Eligible Services under Anthropic BAA* |
Compliance API | ✅ Covered as Eligible Services under Anthropic BAA* |
Computer Use | ✅ Covered as Eligible Services under Anthropic BAA* |
Batch API | ❌ Not covered under Anthropic BAA and not accessible for HIPAA-Ready API users |
Files API [beta] | ❌ Not covered under Anthropic BAA and not accessible for HIPAA-Ready API users |
Skills API [beta] | ❌ Not covered under Anthropic BAA and not accessible for HIPAA-Ready API users |
Code Execution | ❌ Not covered under Anthropic BAA and not accessible for HIPAA-Ready API users |
Web Fetch | ❌ Not covered under Anthropic BAA and not accessible for HIPAA-Ready API users |
External MCP | ⚠️ Available to use but sending data to 3rd parties via this feature isn’t covered under Anthropic’s BAA. Administrators who enable these features are responsible for ensuring their workforce uses them in compliance with applicable legal obligations. |
Data retention periods within a HIPAA-Enabled API Organization are described in Anthropic’s public documentation.
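An application that handles PHI could check each request path against the covered APIs before sending it. This is a minimal sketch for the Messages, Token Counting, and Models APIs only. The function name is hypothetical, and the URL paths aren't listed in this article, so treat them as assumptions and confirm them against the API reference.

```python
from urllib.parse import urlparse

# Assumed paths for the Messages, Token Counting, and Models APIs.
ALLOWED_EXACT_PATHS = frozenset(
    {"/v1/messages", "/v1/messages/count_tokens", "/v1/models"}
)


def path_allowed(url: str) -> bool:
    """Hypothetical guard: allow only known paths, reject everything else."""
    path = urlparse(url).path.rstrip("/")
    # Exact matching keeps sub-paths such as the assumed batch path
    # "/v1/messages/batches" from passing as the Messages API.
    if path in ALLOWED_EXACT_PATHS:
        return True
    # Assumed path for looking up a single model by ID.
    return path.startswith("/v1/models/")


print(path_allowed("https://api.example.com/v1/messages/batches"))  # False
```

A path check sees only the endpoint. Features requested inside a Messages API call need a separate check on the request body.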
Messages API features
The Messages API is covered as an Eligible Service under your BAA. The following Messages API features are covered under your BAA. Messages API features not listed below are not covered under your BAA.
Messages API Feature | Availability |
Prompt Caching | ✅ Covered as Eligible Services under Anthropic BAA* |
Structured Outputs | ✅ Covered as Eligible Services under Anthropic BAA* |
Memory | ✅ Covered as Eligible Services under Anthropic BAA* |
Web Search | ✅ Covered as Eligible Services under Anthropic BAA* |
Bash tool | ✅ Covered as Eligible Services under Anthropic BAA* |
Text Editor tool | ✅ Covered as Eligible Services under Anthropic BAA* |
*Covered under versions of the BAA accepted after 4/1/26
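Because any Messages API feature that isn't listed is not covered, the table works as an allowlist. The sketch below reports which requested features fall outside it. The function and feature labels are hypothetical, and it assumes the footnote's date means April 1, 2026.

```python
from datetime import date

# Hypothetical labels for the six rows in the table.
COVERED_FEATURES = frozenset(
    {
        "prompt_caching",
        "structured_outputs",
        "memory",
        "web_search",
        "bash_tool",
        "text_editor_tool",
    }
)
# Assumption: "4/1/26" is month/day/year.
BAA_CUTOFF = date(2026, 4, 1)


def uncovered_features(requested: set[str], baa_accepted_on: date) -> list[str]:
    """Return the requested features that this table doesn't cover."""
    # The footnote applies only to BAA versions accepted after the cutoff.
    if baa_accepted_on <= BAA_CUTOFF:
        return sorted(requested)
    return sorted(requested - COVERED_FEATURES)


print(uncovered_features({"web_search", "web_fetch"}, date(2026, 5, 1)))
# ['web_fetch']
```

The set holds only the rows in this table. Computer Use is listed separately in the API features table.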
Product BAA coverage by surface
In this table, "the HIPAA configuration" is the configuration that the Primary Owner applies to Claude Code (local mode) and Cowork (local mode). Applying it is a separate step from enabling HIPAA. See Unified Claude Coverage for HIPAA customers.
CLAUDE ENTERPRISE (limited to features listed below) |
Core chat features | BAA coverage status |
Chat | ✅ Eligible under BAA |
Projects (in chat) | ✅ Eligible under BAA ⚠️ Applies to projects in chat only. Does not include projects in other products, which are not covered, even if accessible in your organization. |
Artifacts (in chat) | ✅ Eligible under BAA ⚠️ Applies to artifacts in chat only. Does not include published artifact pages or artifacts in Cowork (local mode) or Code (local mode), which are not covered, even if accessible in your organization. |
File creation & code execution | ✅ Eligible (excluding network access and external websites) |
Voice | ✅ Eligible under BAA |
Web search | ✅ Eligible under BAA |
Research | ✅ Eligible under BAA |
Integrations (3rd-party data flows) | BAA coverage status |
MCPs / Connectors | ⚠️ 3P data flows not covered by Anthropic BAA |
Enterprise Search ("Ask Your Org") | ⚠️ 3P data flows not covered by Anthropic BAA |
Claude in Chrome | ⚠️ 3P data flows not covered by Anthropic BAA |
Skills | ⚠️ Available but not covered under BAA |
Claude Code | BAA coverage status |
Claude Code with a Claude Console API key | ✅ Eligible only with ZDR enabled |
Claude Code in the terminal (via Claude Enterprise sign-in) | ✅ Eligible with the HIPAA configuration applied ✅ Eligible with ZDR enabled (for qualified accounts) |
Claude Code in the Code tab of Claude Desktop | ✅ Eligible with the HIPAA configuration applied ✅ Eligible with ZDR enabled (for qualified accounts) |
Claude Code cloud sessions, whether started from Claude Code on the web, Claude Desktop, or | ❌ Not covered under BAA |
Claude Code Review (beta) | ❌ Not covered under BAA |
Claude Code Security (beta) | ❌ Not covered under BAA |
Claude Code Computer Use (beta) | ❌ Not covered under BAA |
Claude Code Remote Control (beta) | ❌ Not covered under BAA |
Claude Code in the Claude mobile app | ❌ Not covered under BAA |
Claude Code extensions for VS Code and JetBrains | ⚠️ Available but not covered under BAA |
Claude Code through an LLM gateway or a custom base URL | ⚠️ Available but not covered under BAA |
Claude Code through Amazon Bedrock, Google Cloud's Agent Platform, or Microsoft Foundry | ⚠️ Available but not covered under BAA |
Cowork | BAA coverage status |
Cowork in Claude Desktop | ✅ Eligible with the HIPAA configuration applied |
Cowork in the cloud | ❌ Not covered under BAA |
Other beta features | BAA coverage status |
Claude Design (beta) | ❌ Not covered under BAA |
Claude Slides (beta) | ❌ Not covered under BAA |
Claude Docs (beta) | ❌ Not covered under BAA |
CLAUDE PLATFORM (1P API) |
Native 1P API features | BAA coverage status |
Messages API (prompt caching, structured outputs, memory, web search, bash tool, text editor tool) | ✅ Eligible under BAA |
Token Counting, Models, Org Management, Compliance APIs | ✅ Eligible under BAA |
Computer Use | ✅ Eligible under BAA |
Batch API, Files API, Skills API, Code Execution, Web Fetch | ❌ Not covered under BAA |
External MCP | ⚠️ 3P data flows not covered by Anthropic BAA |
ZDR-Eligible (covered under BAA with ZDR) | BAA coverage status |
Claude Code with a Claude Console API key | ✅ Eligible only with ZDR enabled (for qualified accounts) |
CLAUDE IN MICROSOFT FOUNDRY |
API features (with the HIPAA configuration enabled) | BAA coverage status |
Claude API through Microsoft Foundry (Anthropic-hosted or Microsoft-hosted) | ✅ Eligible under BAA. Some features, such as the Compliance API, are not available in Foundry. For a list of unavailable features, see Claude in Microsoft Foundry. |
Please see our Trust Portal for more information about our compliance commitments.
