Does Anthropic crawl data from the web, and how can site owners block the crawler?

Updated over a week ago

In line with industry practice, Anthropic uses robots to gather data from the public web for model development, to search the web, and to retrieve web content at users’ direction. Anthropic uses a different robot for each purpose to give website owners transparency and choice. Below is information on Anthropic’s three robots and how to set your site preferences to allow the ones you want accessing your content and limit the ones you don’t.

| Bot | Use | What happens when you disable it |
| --- | --- | --- |
| ClaudeBot | ClaudeBot helps enhance the utility and safety of our generative AI models by collecting web content that could contribute to their training. | Restricting ClaudeBot access signals that the site's future materials should be excluded from our AI model training datasets. |
| Claude-User | Claude-User supports Claude AI users. When individuals ask Claude questions, it may access websites using the Claude-User agent. | Claude-User allows site owners to control which sites can be accessed through these user-initiated requests. Disabling Claude-User on your site prevents our system from retrieving your content in response to a user query, which may reduce your site's visibility for user-directed web search. |
| Claude-SearchBot | Claude-SearchBot navigates the web to improve search result quality for users. It analyzes online content specifically to enhance the relevance and accuracy of search responses. | Disabling Claude-SearchBot on your site prevents our system from indexing your content for search optimization, which may reduce your site's visibility and accuracy in user search results. |
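Because each Bot has its own name, you can give each one its own rules. The following is a minimal sketch of one possible policy: opting out of training collection while staying available to user requests and search. It checks the policy with Python's standard robots.txt parser, which is only a stand-in for how Anthropic's Bots read the file. The URL and the helper name access_by_bot are hypothetical.

```python
from urllib.robotparser import RobotFileParser

# One possible policy: block training collection, allow the other two Bots.
ROBOTS_TXT = """\
User-agent: ClaudeBot
Disallow: /

User-agent: Claude-User
Allow: /

User-agent: Claude-SearchBot
Allow: /
"""


def access_by_bot(robots_txt, url):
    """Hypothetical helper: map each Bot name to whether it may fetch url."""
    # Assumption: Python's parser approximates how the Bots interpret the rules.
    parser = RobotFileParser()
    parser.parse(robots_txt.splitlines())
    bots = ("ClaudeBot", "Claude-User", "Claude-SearchBot")
    return {bot: parser.can_fetch(bot, url) for bot in bots}


# example.com is a placeholder domain.
print(access_by_bot(ROBOTS_TXT, "https://example.com/article"))
# {'ClaudeBot': False, 'Claude-User': True, 'Claude-SearchBot': True}
```

A rule addressed to ClaudeBot does not apply to the other two names, so to limit all three you would write a Disallow rule covering each of them.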

As part of our mission to build safe and reliable frontier systems and advance the field of responsible AI development, we’re sharing the principles by which we collect data as well as instructions on how to opt out of our crawling going forward:

  • Our collection of data should be transparent. Anthropic uses the Bots described above to access web content.

  • Our crawling should not be intrusive or disruptive. We aim for minimal disruption by pacing how quickly we crawl the same domain and by respecting Crawl-delay where appropriate.

  • Anthropic’s Bots respect “do not crawl” signals by honoring industry standard directives in robots.txt.

  • Anthropic’s Bots respect anti-circumvention technologies (e.g., we will not attempt to bypass CAPTCHAs on the sites we crawl).

To let you limit crawling activity, we support the non-standard Crawl-delay extension to robots.txt. For example:

    User-agent: ClaudeBot
    Crawl-delay: 1
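To get a feel for what a given value implies, here is a minimal sketch that reads the delay and converts it into an upper bound on request rate. It assumes the common reading of Crawl-delay as the minimum number of seconds between requests; since the directive is non-standard, actual behavior may differ. The helper name max_requests_per_hour is hypothetical.

```python
from urllib.robotparser import RobotFileParser

ROBOTS_TXT = """\
User-agent: ClaudeBot
Crawl-delay: 1
"""


def max_requests_per_hour(robots_txt, agent):
    """Hypothetical helper: request ceiling per hour, or None if no delay applies."""
    parser = RobotFileParser()
    parser.parse(robots_txt.splitlines())
    delay = parser.crawl_delay(agent)
    if not delay:
        return None
    # Assumption: the value is the minimum gap between requests, in seconds.
    return 3600 // delay


print(max_requests_per_hour(ROBOTS_TXT, "ClaudeBot"))    # 3600
print(max_requests_per_hour(ROBOTS_TXT, "Claude-User"))  # None
```

Under that assumption, raising the value to 10 would lower the ceiling to 360 requests per hour.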

To block a Bot from your entire website, add a Disallow rule for it to the robots.txt file in your top-level directory. Please do this for every subdomain that you wish to opt out. For example:

    User-agent: ClaudeBot
    Disallow: /
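A robots.txt file covers only the host that serves it, which is why each subdomain needs its own rule. The sketch below shows one way to spot a subdomain that was missed. The hostnames, their file contents, and the helper name hosts_still_open are hypothetical, and Python's standard parser stands in for the Bot.

```python
from urllib.robotparser import RobotFileParser

# Hypothetical contents of /robots.txt as served by each host.
ROBOTS_BY_HOST = {
    "example.com": "User-agent: ClaudeBot\nDisallow: /\n",
    "docs.example.com": "User-agent: ClaudeBot\nDisallow: /\n",
    "blog.example.com": "User-agent: *\nDisallow: /drafts/\n",
}


def hosts_still_open(robots_by_host, agent):
    """Hypothetical helper: list hosts whose root path agent may still fetch."""
    open_hosts = []
    for host, robots_txt in robots_by_host.items():
        # Each host is evaluated only against its own file.
        parser = RobotFileParser()
        parser.parse(robots_txt.splitlines())
        if parser.can_fetch(agent, f"https://{host}/"):
            open_hosts.append(host)
    return open_hosts


print(hosts_still_open(ROBOTS_BY_HOST, "ClaudeBot"))  # ['blog.example.com']
```

Here the rule on example.com has no effect on blog.example.com, so that subdomain would need the same two lines added to its own file.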

Opting out of crawling by Anthropic’s Bots requires modifying the robots.txt file as described above. Alternate methods, such as blocking the IP addresses from which Anthropic’s Bots operate, may not work correctly or guarantee a lasting opt-out, because they prevent us from reading your robots.txt file. If a crawler’s source IP address is on this list, the crawler is coming from Anthropic.
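The IP list is useful for verifying traffic rather than blocking it, since any client can put a Bot’s name in its User-Agent header. Below is a minimal sketch of such a check. The ranges shown are reserved documentation addresses, not Anthropic’s; substitute the published values. The helper name is_listed_source is hypothetical.

```python
from ipaddress import ip_address, ip_network

# Placeholder ranges reserved for documentation. These are NOT Anthropic's addresses.
LISTED_RANGES = [ip_network(entry) for entry in ("192.0.2.0/24", "2001:db8::/32")]


def is_listed_source(source_ip, ranges=LISTED_RANGES):
    """Hypothetical helper: True if source_ip falls inside any listed range."""
    address = ip_address(source_ip)
    return any(address in network for network in ranges)


print(is_listed_source("192.0.2.10"))   # True
print(is_listed_source("203.0.113.5"))  # False
```

If your site sits behind a proxy or CDN, make sure the address you test is the original client’s and not the proxy’s.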

You can learn more about our data handling practices and commitments at our Help Center. If you have further questions, or believe that our Bots may be malfunctioning, please reach out to [email protected]. Please write from an email address on the domain you are contacting us about, as it is otherwise difficult to verify reports.

You can be notified of substantial changes to this article by completing the notification form.
