I have a zero data retention agreement with Anthropic. What products does it apply to?

This article covers certain commercial products, including the Anthropic Messages API and Claude Code on Enterprise plans. For our consumer products, such as Claude Free, Pro, and Max (including when accounts on those plans use Claude Code), see here.

Subject to Anthropic’s approval, some Claude Platform (Claude API) and Claude Code for Enterprise customers may have zero data retention arrangements, under which Anthropic does not store their inputs or outputs except where needed to comply with law or combat misuse or harm. Under these arrangements, Anthropic still retains User Safety classifier results to enforce our Usage Policy. These arrangements are distinct from Anthropic’s default approach to data retention.

Under these arrangements, zero data retention applies only to eligible Anthropic APIs, Anthropic products that use your Commercial organization API key (including Claude Code accessed via the API), and Claude Code for Enterprise plans. To learn more about eligible Anthropic APIs, see our Developer Docs. To learn more about Claude Code on Enterprise plans, see our Claude Code Docs.

Additionally, for Covered Models, we require limited data retention and review as part of our safety work. To learn more about Covered Models and these requirements, see here.

If you’re a current or prospective customer of the Claude Platform or of Claude Code on an Enterprise plan and have questions about zero data retention (ZDR), please reach out to our Sales Team. ZDR requests are reviewed and applied on a per-organization basis, so if you have multiple organizations, please let our Sales Team know. Claude Platform users can confirm that ZDR is applied to their account under Settings > Privacy Controls > Data retention period.

Anthropic’s Business Associate Agreement (BAA) is available only to customers who use our HIPAA-eligible services, including those that qualify for zero data retention. If you have questions about the BAA, please also read this article. As part of the BAA, customers of Anthropic’s HIPAA-eligible services are subject to certain configuration requirements and to limitations on which features and integrations are available (e.g., the BAA would not apply to use of the web search functionality).
