How to get support

This guide explains how to get support for your Claude or Console account. Different support options are available depending on your plan. Support is provided in writing through the support messenger and email. We don't offer phone support.

Pro and Max plans, Team and Enterprise plan owners, and Console Admins

You have full access to:

  • All help documentation

  • Fin, our AI support bot

  • Further assistance from our Product Support team

While we don't offer phone or live chat support, our Product Support team will gladly assist you through our support messenger.

Note for Enterprise admins: Primary Owners and Owners can configure which members of their organization reach human support by designating support contacts. By default, Admins and Owners keep human support access. For configuration details, see Designate support contacts for human support.

Seeking support for Claude

  1. Log in to your Claude account.

  2. Click your initials or name in the lower left corner and select "Get help" from the menu.

  3. In the support messenger, you can:

    • Search help resources

    • Chat with Fin, our AI support bot

  4. Click "Send us a message" to start chatting with Fin.

  5. Click "Accept," then select your issue from the available options.

  6. Depending on the selected issue, provide additional details when prompted.

  7. If your issue requires additional investigation or input from our Product Support team, Fin will pass your inquiry along. The team's reply appears in this same conversation. You'll see it in the messenger and receive a copy by email at the address on your Claude account, so you don't need to keep this window open.

Seeking support for the Claude API or Console

  1. Log in to your Console account.

  2. Click your initials or name in the lower left corner of the Console and select "Get help" from the menu.

  3. The support messenger opens in the lower right corner of the Console.

  4. In the support messenger, you can:

    • Search help resources

    • Chat with Fin, our AI support bot

  5. Click "Send us a message" to start chatting with Fin.

  6. Click "Accept," then select your issue from the available options.

  7. Depending on the selected issue, provide additional details when prompted.

  8. If your issue requires additional investigation or input from our Product Support team, Fin will pass your inquiry along. The team's reply appears in this same conversation. You'll see it in the messenger and receive a copy by email at the address on the account you signed in with, so you don't need to keep this window open.

Seeking support for any account type from the Help Center

If you're logged in to your Claude or Console account, click the icon in the lower right corner of any Help Center page to open the support messenger and start chatting with Fin.

What happens after you message us

Support is asynchronous. After your request reaches our team, a specialist investigates and replies in the same conversation. Response times vary by plan and by the severity of the issue.

Chat and email are the same conversation

  • Every reply we send appears in the support messenger and is emailed to the address on your Claude account (the account you were signed in with when you started the conversation).

  • Replying to that email continues the same conversation. You don't need to return to the chat, and you can close the chat window at any time without missing our reply.

  • Keep one conversation per issue. Opening a second request for the same problem creates a duplicate that has to be re-triaged, which usually slows the answer down. If you haven't heard back, reply in your existing conversation instead.

Keep colleagues in the loop

  • A conversation started in the messenger includes only you. To bring in a colleague, such as the affected user or your IT admin, reply to the conversation from the email thread and cc them. Their replies join the same conversation.

  • If you're reporting an issue on behalf of someone else, your first message should include their work email address, any error messages or screenshots, and when the issue started. This avoids an extra round of questions.

  • Enterprise organizations can also designate support contacts.

Team and Enterprise plan non-owners, and Console non-Admins

You'll chat with Fin, our AI support bot, to get answers to your questions.

Team plans and Console organizations

Human specialist support isn't directly available for your seat type. If Fin can't resolve your issue and you need to escalate to our team of human specialists, your account's Primary Owner, Owner, or Console Admin can reach out on your behalf.

Enterprise plans

Primary Owners and Owners can designate support contacts: members who can reach human support without holding an Owner role. If you're a designated support contact, you'll have the option to wait for a human when chatting with Fin. Otherwise, Fin will handle your conversation, and if escalation is needed, your account's Primary Owner, Owner, or a designated support contact can reach out on your behalf.

For configuration details, see Designate support contacts for human support.

Free Claude users

Free Claude users have access to:

  • All help documentation

  • Fin, our AI support bot

  • Account deletion support in cases where self-serve is unavailable

To get support:

  1. Log in to your Claude.ai account.

  2. Click your initials or name in the lower left corner.

  3. Select "Get help."

  4. Use the support messenger to:

    • Search help resources

    • Chat with Fin, our AI support bot

Unable to log in?

If you can't access your account, we can still help with:

  1. Account deletion

  2. Data exports

  3. Subscription support

To request assistance:

  1. Click the message icon in the lower right corner of the Help Center.

  2. Start a conversation.

  3. Select "I can't login."

About subscription support

If you're a paid subscriber having trouble accessing your account, our team can:

  • Help locate login information

  • Process subscription cancellations

  • Check refund eligibility

Note: To assist with these tasks, we need to validate details about your account and the payment method used.

Designated point of contact for users in the EU

Users in the EU can learn how to find the single point of contact under the Digital Services Act (DSA) here: Designated point of contact for users in the EU.

Report compliance concerns - UK and Australian users

  • Users in the UK can find instructions for reporting non-compliance with UK Online Safety Act (OSA) duties here: Report a concern. This includes reports related to illegal content safety duties, content reporting obligations, freedom of expression and privacy, or the use of proactive technology by Anthropic in breach of Anthropic's Terms of Service.

  • Users in Australia can find instructions for reporting non-compliance with the Designated Internet Services (DIS) Standard, along with information about the role and functions of the eSafety Commissioner, here: Report a Concern: Australian DIS Standard compliance.

Frequently asked questions

Do you offer phone or video support?

No. Support is provided in writing through the messenger and email. Enterprise customers who need a live working session can arrange one through their Anthropic account team.

Can I close the chat window while I wait?

Yes. Replies are delivered to the messenger and to your account email, so you won't miss one.

Which email address will you use to reply?

The email address on the Claude account you were signed in with when you started the conversation.

I haven't heard back. Should I open another request?

No. Reply in your existing conversation, either in the messenger or by email. The conversation moves back into the queue with its history intact.

I have a business-critical outage. Is there a faster path?

Organization owners and admins on qualifying Enterprise plans have prioritized options in the messenger. Platform status is always available on our status page.

Does chatting with Fin impact Claude usage or spend limits?

No. Chatting with Fin doesn't impact Claude usage or spend limits.
