What Cookies Does Anthropic Use?

The following tables provide brief descriptions of the cookies used on Anthropic websites.

These tables may be updated from time to time. For more information on how and why we use cookies, please see our Cookie Policy.

Necessary Cookies

Necessary cookies provide the basic functionality of our Services, such as authentication, site preferences (including your cookie opt-out preference), and security. These cookies cannot be refused.

| Cookie Name | Purpose | Domain | First or Third Party | Lifespan |
| --- | --- | --- | --- | --- |
| sessionKey | Authentication | .anthropic.com, .claude.ai, console.anthropic.com | First | 1 month |
| sessionKeyV2 | Authentication | .anthropic.com, .claude.ai, console.anthropic.com | First | 1 hour |
| activitySessionId | Authentication | .anthropic.com, claude.ai, .console.anthropic.com | First | 12 hours |
| CH-prefers-color-scheme | Preferences | .anthropic.com, claude.ai, .console.anthropic.com | First | 1 year |
| lastActiveOrg | Preferences | .anthropic.com, claude.ai | First | 1 year |
| __ssid | Security | .anthropic.com, .claude.ai | First | 13 months |
| anthropic-device-id | Security | claude.ai, .console.anthropic.com | First | 10 months |
| anthropic-consent-preferences | Security | .anthropic.com, .claude.ai | First | 1 year |
| console-sidebar-expanded | Preferences | .anthropic.com, .claude.ai | First | 1 year |
| user-sidebar-visible-on-load | Preferences | .claude.ai | First | 1 year |
| cai_touch | Security | .claude.ai | First | 1 year |
| __stripe_mid | Security | .anthropic.com, .claude.ai | Stripe | 1 year |
| __cf_bm | Security | .anthropic.com, claude.ai, .console.anthropic.com | Cloudflare | 30 minutes |
| cf_clearance | Security | .anthropic.com, claude.ai, .console.anthropic.com | Cloudflare | 1 year |
| Google security cookies (various) | Functionality and Security | .google.com | Google | Various |
| intercom-device-id-####### | Functionality and Security | .anthropic.com, .claude.ai | Intercom | 9 months |
| intercom-id-####### | Support Preferences | .anthropic.com, .claude.ai | Intercom | 1 week |
| intercom-session-####### | Support Preferences | .anthropic.com, .claude.ai | Intercom | 1 week |
| __Secure-ROLLOUT_TOKEN | Functionality | .anthropic.com, .claude.com | YouTube | 6 months |
| __Secure-YEC | Security | .anthropic.com, .claude.com | YouTube | 13 months |
| __Secure-YENID | Security | .anthropic.com, .claude.com | YouTube | 13 months |
| __Secure-YNID | Support Preferences | .anthropic.com, .claude.com | YouTube | 6 months |
| VISITOR_INFO1_LIVE | Security, Advertising | .anthropic.com, .claude.com | YouTube | 6 months |
| VISITOR_PRIVACY_METADATA | Functionality | .anthropic.com, .claude.com | YouTube | 6 months |
| YSC | Security | .anthropic.com, .claude.com | YouTube | Session |
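For readers curious how the Domain and Lifespan columns generally correspond to HTTP cookie attributes, here is a minimal sketch that builds a Set-Cookie header value with Python's standard library. The cookie name, domain, and lifespan for the first example come from the table above; the helper build_set_cookie, the cookie values, the name example-session, the Path attribute, and treating "1 year" as 365 days are assumptions for illustration only. This is not the code our Services use.

```python
from http.cookies import SimpleCookie
from typing import Optional

# Assumption: "1 year" is approximated as 365 days.
ONE_YEAR_SECONDS = 365 * 24 * 60 * 60


def build_set_cookie(name: str, value: str, domain: str,
                     max_age: Optional[int] = None) -> str:
    """Hypothetical helper: return the value of a Set-Cookie header."""
    jar = SimpleCookie()
    jar[name] = value
    jar[name]["domain"] = domain  # the Domain column
    jar[name]["path"] = "/"       # assumption: cookie applies to all paths
    if max_age is not None:
        # The Lifespan column, expressed in seconds.
        jar[name]["max-age"] = max_age
    # With neither Max-Age nor Expires, the cookie is a session cookie.
    return jar[name].OutputString()


# The value "true" is a hypothetical placeholder.
persistent = build_set_cookie("user-sidebar-visible-on-load", "true",
                              ".claude.ai", ONE_YEAR_SECONDS)
# Hypothetical cookie name and value, with a "Session" lifespan.
session_only = build_set_cookie("example-session", "abc123", ".claude.com")

print(persistent)
print(session_only)
```

A fixed lifespan such as "1 year" typically maps to a Max-Age or Expires attribute, while a "Session" lifespan means neither is set and the browser may discard the cookie when the session ends.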

Analytics Cookies

Analytics cookies are not necessary to deliver our Services, but they help improve their performance, for example by analyzing website traffic or performance, or by helping us understand how you interact with our website or Services. You can control how and when your personal data is shared or used through the options listed under Cookie Settings below, including enabling global privacy controls.

| Cookie Name | Purpose | Domain | First or Third Party | Lifespan |
| --- | --- | --- | --- | --- |
| ajs_anonymous_id, ajs_user_id | Performance and Analytics | .anthropic.com, claude.ai | First | 1 year |
| Google Analytics cookies (various) | Performance and Analytics | Various | Google | Various |
| li_giant | Conversion Tracking Analytics | .anthropic.com, claude.ai | LinkedIn | 7 days |
| oribi_cookie_test | Conversion Tracking Analytics | .anthropic.com, claude.ai | LinkedIn | Session |
| oribili_user_guid | Analytics | .anthropic.com, claude.ai | LinkedIn | 1 year |
| ln_or | Analytics | .anthropic.com, claude.ai | LinkedIn | 1 day |

Marketing Cookies

Marketing cookies are not necessary to deliver our Services, but they help us market our Services more effectively to users who we, our service providers, and our business partners believe may be interested in them. They also provide us with aggregated reporting and tell us when marketing content has been shown to you. You can control how and when your personal data is shared or used through the options listed under Cookie Settings below, including enabling global privacy controls.

| Cookie Name | Purpose | Domain | First or Third Party | Lifespan |
| --- | --- | --- | --- | --- |
| Google Advertising cookies (various) | Targeted Marketing | Various | Google | Various |
| _fbc | Targeted Marketing | .anthropic.com, claude.ai | Facebook | 2 years |
| _fbp | Targeted Marketing | .anthropic.com, claude.ai | Facebook | 90 days |
| _rdt_uuid | Targeted Marketing | .anthropic.com, claude.ai | Reddit | 1 year |
| _rdt_cid | Targeted Marketing | .anthropic.com, claude.ai | Reddit | 1 year |
| _ttclid | Targeted Marketing | .anthropic.com, claude.ai | TikTok | 90 days |
| guest_id | Targeted Marketing | .twitter.com | Twitter | 348 days |
| guest_id_ads | Targeted Marketing | .twitter.com | Twitter | 348 days |
| guest_id_marketing | Targeted Marketing | .twitter.com | Twitter | 348 days |
| personalization_id | Targeted Marketing | .twitter.com | Twitter | 348 days |
| muc | Targeted Marketing | .t.co | Twitter | 400 days |
| muc_ads | Targeted Marketing | .t.co | Twitter | 400 days |
| _uetsid | Targeted Marketing | claude.ai, claude.com | Microsoft | 1 day |
| _uetvid | Targeted Marketing | claude.ai, claude.com | Microsoft | 390 days |
| _uetmsclkid | Targeted Marketing | claude.ai, claude.com | Microsoft | 90 days |
| MUID | Targeted Marketing | bing.com | Microsoft | 390 days |

Cookie Settings

You can control how and when your personal data is shared or used in the following ways:

  1. Clicking on "Terms and policies > Privacy choices" in the footer of our main website (anthropic.com)

  2. Clicking on "Settings > Help > Your privacy choices" in the overflow menu of claude.ai

  3. Enabling global privacy controls in your browser
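The third option generally works by having the browser send a Global Privacy Control signal, the request header Sec-GPC: 1. The following is a minimal sketch of how a website could read that signal and combine it with a saved privacy choice, using the three cookie categories described above. The function names, the opted_out parameter, and the rule that either signal turns off both analytics and marketing cookies are assumptions for illustration; this is not a description of how our Services process the signal.

```python
from typing import Mapping, Set


def gpc_enabled(headers: Mapping[str, str]) -> bool:
    """Hypothetical helper: True if the request carries Sec-GPC: 1."""
    # HTTP header names are case-insensitive, so compare in lowercase.
    return any(
        name.lower() == "sec-gpc" and value.strip() == "1"
        for name, value in headers.items()
    )


def allowed_categories(headers: Mapping[str, str],
                       opted_out: bool = False) -> Set[str]:
    """Hypothetical helper: cookie categories that may be set.

    opted_out stands in for a choice saved through a privacy settings page.
    """
    # Necessary cookies cannot be refused, so they are always included.
    categories = {"necessary"}
    # Assumption: either signal disables both optional categories.
    if not (opted_out or gpc_enabled(headers)):
        categories |= {"analytics", "marketing"}
    return categories


print(sorted(allowed_categories({"Sec-GPC": "1"})))  # ['necessary']
print(sorted(allowed_categories({})))  # ['analytics', 'marketing', 'necessary']
```

Because the browser sends the header with its requests, a site can honor the preference without the user having opened that site's settings page.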
