Terms of Service Updates

Updated yesterday

At Anthropic, we review our policies and terms to ensure we’re providing the highest level of protection and clarity for our users. This support article covers the changes to our Consumer Terms of Service that take effect April 15, 2024.

We encourage you to read our updated Terms of Service in full, but here is a summary of key changes:

  • Enhanced clarity. With some help from Claude, we reorganized and simplified our Terms of Service to make them easier to understand.

  • “Provider” definition. We updated the definition of “Providers” to include our affiliates, licensors, distributors, and service providers. We also clarified that our Providers are intended third-party beneficiaries of specified disclaimers and limitations of liability.

  • Software updates. We clarified our terms about software updates, including that we may offer automatic updates to ensure our users have access to the latest version of our software.

  • Open source. We clarified that our software may include open source software and described how open source license terms interact with our Consumer Terms of Service.
