Consumer Terms of Service Updates

Updated yesterday

This support article covers the changes to our Consumer Terms of Service that take effect May 1, 2024. At Anthropic, we review our policies and terms to ensure we’re providing the highest level of protection and clarity for our users.

We encourage you to read our updated Consumer Terms of Service in full. At a high level, the latest updates clarify how you can pay for and manage your subscription to our consumer services (like Claude Pro) if you purchased it through an app.

In case you haven't heard, Claude is now available as an iOS app via the Apple App Store, putting the power of AI right in your pocket! And for businesses looking to supercharge their productivity, the new Team plan helps you collaborate with Claude like never before.
