Who owns and manages the data of my team?

Updated yesterday

This article provides important information about the account you use under your organization's Claude for Work plan (Team or Enterprise). It includes the details about data access and control that were shared with you when your account was set up.

This article is about our commercial products, such as Claude for Work and the Anthropic API. For our consumer products, such as Claude Free, Pro, and Max (including when accounts on those plans use Claude Code), see here.

Account Management

Your organization's designated Primary Owner manages your Claude for Work account and all associated data. The Primary Owner can request access to your user data through data exports, which may contain your conversations with Claude, uploaded files, and usage patterns. The Primary Owner can also remove your access to the Claude for Work plan account if necessary.

Your organization determines which Claude services and features you can access in your Claude for Work plan account, and it may choose to limit certain functionality.

Governing Agreements

The use of your Claude for Work plan account is governed by the agreement between Anthropic and your organization. Please contact your Primary Owner for details of this agreement.

Anthropic’s Privacy Policy describes how we collect, use, and share personal information when we act as a data controller in providing the Claude services to your organization. However, the Anthropic Consumer Terms of Service and Privacy Policy do not apply to use of the Claude for Work plan where Anthropic acts as the data processor.

Organizational Policies

Your organization may have its own internal policies on use of the Claude for Work plan. Please ask your Primary Owner for guidance.

Questions about Privacy

If you have questions about data privacy in your Claude for Work plan account, please contact your organization's account owner(s).
