Does Anthropic Act as a Data Processor or Controller?

Updated over a month ago

This article is about our commercial products, such as Claude for Work and the Anthropic API. For our consumer products, such as Claude Free, Pro, and Max (including when accounts on those plans use Claude Code), see here.

Under our Commercial Terms of Service, when a commercial customer creates a Claude for Work account (Team or Enterprise plan), the customer is the "Controller" of the data submitted by its Users. This means:

  • The customer controls who can be a member of its team and instructs us on how submitted data can be used.

  • The customer may access and export data (such as conversation history) submitted by its Users.

  • Anthropic acts as a "Processor" of the data on behalf of the customer. Anthropic processes the data only as instructed by the customer, in order to provide the Claude service.

  • Anthropic does not use the data you share when using our commercial products to train our models, unless you choose to participate in our Development Partner Program.

In summary, for Claude for Work, the customer organization maintains control over its Users' data, and Anthropic processes that data only to provide the service on the customer's behalf, in accordance with our agreement. Consult your organization's administrators regarding Claude usage policies.
