Please refer to our Privacy Center for more information about this.

Related Articles

What Certifications has Anthropic obtained?
How does Anthropic protect the personal data of Claude users?
Supplemental Anthropic Interviewer Privacy Policy
Privacy rights requests relating to Anthropic’s training data
Anthropic Interviewer sessions completed after September 29, 2026