Export your Claude data

Data exports are available to individual Claude users on Free, Pro, Max, and Ultra plans. An export includes your conversation data, the user data for your account, and any voice recordings you've shared with Anthropic. It lists artifacts as links. It doesn’t include the original files you uploaded, and it doesn’t yet include your saved Personal Finance dashboard.

Exports also include your saved monthly recaps, with some exceptions. For details, see “Is my recap in my data export?” in “See your monthly recap”.

If you’re on a Team or Enterprise plan, you can export your own data once an organization Owner or Primary Owner turns on the “Allow members to export their own data” setting. Primary Owners export the whole organization’s data instead.

Individual Claude users can export user information and chat history from Settings > Privacy on the web app or Claude Desktop. It's not possible to run an export from Claude for iOS or Android.

To export your data:

  1. Go to Settings > Privacy on the web app or Claude Desktop.

  2. Click “Export data”.

Once the export has been processed, you will receive a download link via email.

Please note:

  • There may be a small delay while the export is generated.

  • The email will be sent to the address associated with your account.

  • You must be signed in to your account to download your data using this link.

  • The download link will expire 24 hours after it's created, and it may work only once, so download the file right away.

  • If your link expires, you can request a new one by repeating the export process. The exception is a link emailed to you because your personal account closed: you can't repeat that export. If that link has expired or won't open, contact Support soon, because the export can't be sent again once the account's data is deleted. An owner of your organization may need to contact Support for you.
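
If you want to track the 24-hour window, the minimal sketch below estimates how long a link has left. The function name time_left and the sample times are hypothetical. It assumes you know roughly when the link was created. The email's timestamp is only an approximation, since the link may have been created slightly earlier.

```python
from datetime import datetime, timedelta, timezone

# The link expires 24 hours after it's created.
LINK_LIFETIME = timedelta(hours=24)


def time_left(created_at: datetime, now: datetime) -> timedelta:
    """Hypothetical helper: time remaining before the link expires, never negative."""
    remaining = created_at + LINK_LIFETIME - now
    return max(remaining, timedelta(0))


# Hypothetical sample times. Assumption: created is close to the link's creation time.
created = datetime(2025, 3, 1, 9, 0, tzinfo=timezone.utc)
checked = datetime(2025, 3, 2, 6, 30, tzinfo=timezone.utc)
print(time_left(created, checked))  # 2:30:00
```

Time remaining doesn't guarantee the link still works, because it may work only once.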


Export your data on a Team or Enterprise plan

If you’re on a Team or Enterprise plan, you can export your own chats by following the steps above once an owner turns on the “Allow members to export their own data” setting for your organization. If you don’t see the “Export data” button, ask an owner whether the setting is on. The export includes your own chats and links to artifacts you own. It doesn’t include the contents of files you uploaded. If you leave the organization, you may not be able to open those links.

Important: Primary Owners don’t see the “Export data” button in their personal settings. Primary Owners export the whole organization’s data from Organization settings > Data and privacy instead. Learn more about exporting your organization’s data.
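
The plan and role rules above can be summarized as a small decision sketch. The function name export_route, its parameters, and the lowercase plan labels are hypothetical and aren't part of any Claude API. The sketch assumes you're on the web app or Claude Desktop, and that everyone in an organization other than a Primary Owner follows the member rules.

```python
# Hypothetical labels for the plans named in this article.
INDIVIDUAL_PLANS = {"free", "pro", "max", "ultra"}
ORG_PLANS = {"team", "enterprise"}


def export_route(plan: str, is_primary_owner: bool = False,
                 member_exports_on: bool = False) -> str:
    """Hypothetical helper: where to start an export (web or desktop assumed)."""
    if plan in INDIVIDUAL_PLANS:
        return "Settings > Privacy"
    if plan not in ORG_PLANS:
        raise ValueError(f"Unknown plan: {plan}")
    if is_primary_owner:
        # Primary Owners export the whole organization's data instead.
        return "Organization settings > Data and privacy"
    # Assumption: anyone who isn't a Primary Owner follows the member rules.
    if member_exports_on:
        return "Settings > Privacy"
    return "Ask an owner whether the member export setting is on"


print(export_route("team", member_exports_on=True))  # Settings > Privacy
```

The Primary Owner check comes before the setting check because Primary Owners don't see the personal “Export data” button.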


Artifacts in your export

Note: We’re removing artifacts’ saved data from exports. Until this change reaches you, your export may still include it.

Your export includes a list of artifacts with a link to each one. The list can also include details such as title, description, type, dates, view counts, and how many people each artifact is shared with.

Your export also includes your Claude profile, a list of the artifacts you added (or asked to add) to your profile or Explore, and the hearts you've given. Each heart shows when you gave it, plus the artifact's link if the artifact is still public.

The export doesn’t include artifacts’ text, files, saved data, comments, or earlier versions. It also doesn’t include files uploaded to artifacts. The list doesn’t include deleted artifacts or legacy artifacts (made in a chat before September 16, 2026). The text of a legacy artifact is usually in its chat.

To open a link, sign in with an active Claude account that has access to the artifact. A link won’t open if the artifact is no longer available. To keep your own copy, open the artifact, then export or download it if that option is available. Learn more about viewing and exporting artifacts.

A large export may split the list across several ZIP files. Unzip each file into its own folder, because files from one part may overwrite files from another.
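
If you have many parts, a short script can do this for you. The minimal sketch below uses Python's standard zipfile module. The function name unzip_parts is hypothetical, and the sketch assumes all the ZIP files sit in one folder and have names ending in .zip.

```python
import zipfile
from pathlib import Path


def unzip_parts(source_dir: Path, dest_dir: Path) -> list:
    """Hypothetical helper: extract each ZIP into a folder named after it."""
    folders = []
    # Assumption: every part of the export is a .zip file directly in source_dir.
    for zip_path in sorted(source_dir.glob("*.zip")):
        # One folder per ZIP, so same-named files in different parts can't collide.
        target = dest_dir / zip_path.stem
        target.mkdir(parents=True, exist_ok=True)
        with zipfile.ZipFile(zip_path) as archive:
            archive.extractall(target)
        folders.append(target)
    return folders
```

For example, with the hypothetical folder names downloads and unzipped, calling unzip_parts(Path("downloads"), Path("unzipped")) creates one subfolder under unzipped for each ZIP file in downloads.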

Important: Save any artifacts you want to keep before you delete or close your account. You can’t open the links afterward. The export we email you when your personal account closes doesn’t include artifacts.


Can I import or migrate this data to another Claude account?

Exported data can't be imported into another personal Claude account, and we don't support migrating data between personal accounts.

If you're joining a Team or Enterprise organization, you can bring much of your work, though not all of it, directly into the organization's workspace without an export. You can do this only if you use the same email address for your personal account and your organization. For details, see “Move your personal Claude account to a Team or Enterprise organization”.
