Export your Claude data

Data exports are available to individual Claude users on Free, Pro, Max, and Ultra plans. An export includes:

  • Your conversation data and the user data for your account.

  • Any voice recordings you've shared with Anthropic.

  • On Pro, Max, and Ultra plans, your Claude Duet chats, working notes, and scheduled tasks, but not your files.

  • Your saved monthly recaps, with some exceptions. For details, see “Is my recap in my data export?” in “See your monthly recap”.

  • Your artifacts, listed as links.

An export doesn't include the original files you uploaded, and it doesn’t yet include your saved Personal Finance dashboard.

If you’re on a Team or Enterprise plan, you can export your own data once an organization Owner or Primary Owner turns this on. Primary Owners export the whole organization’s data instead.

Individual Claude users can export their user information and chat history from the web app or Claude Desktop. You can't run an export from Claude for iOS or Android.

To export your data:

  1. Go to Settings > Privacy.

  2. Click “Export data”.

Once the export is ready, you'll receive a download link by email.

Please note:

  • There may be a short delay while the export is generated.

  • The email will be sent to the address associated with your account.

  • You must be signed in to your account to use the download link.

  • The download link expires 24 hours after it's created and may work only once, so download the file right away.

  • If only a small file called manifest.json downloads, open it to find the links to your data. While you're signed in to the same account, open one link at a time and let each file finish downloading.

  • Some newer chats may be in a separate ZIP file. Unzip each file into its own folder, because files with the same name may overwrite each other. In these chats, long tool results may be shortened and some details left out.

  • The export we email when a personal account closes may be missing some newer chats or their messages, so export your data before your account closes.

  • If your link expires, repeat the export process to get a new one. You can't repeat the export if the link was emailed to you because your personal account closed. If that link has expired or won't open, contact Support soon: once the account's data is deleted, the export can't be sent again. An owner of your organization may need to contact Support on your behalf.
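
If you received only manifest.json, the short script here can list the links inside it so you can open them one at a time. It's a minimal sketch, assuming the file is valid JSON and stores each link as a full web address. Because this article doesn't describe the file's layout, the script doesn't rely on any field names. The function names are hypothetical.

```python
import json
from pathlib import Path


def find_links(node):
    """Hypothetical helper: collect every http(s) string in a parsed JSON value."""
    if isinstance(node, str):
        # Assumption: links are stored as complete web addresses.
        return [node] if node.startswith(("https://", "http://")) else []
    if isinstance(node, dict):
        children = node.values()
    elif isinstance(node, list):
        children = node
    else:
        return []  # Numbers, booleans, and null can't hold a link.
    return [link for child in children for link in find_links(child)]


def links_in_manifest(path):
    """Hypothetical helper: return the file's links in order, without duplicates."""
    data = json.loads(Path(path).read_text(encoding="utf-8"))
    return list(dict.fromkeys(find_links(data)))


if __name__ == "__main__":
    manifest = Path("manifest.json")  # Assumption: run from the download folder.
    if manifest.exists():
        for number, link in enumerate(links_in_manifest(manifest), start=1):
            print(f"{number}. {link}")
```

The script only prints the links and doesn't download them, because you need to be signed in to the same account to open them. Open each one in your browser and let the file finish downloading before you open the next.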


Export your data on a Team or Enterprise plan

If you’re on a Team or Enterprise plan, you can export your own chats by following the steps above once an owner turns on the “Allow members to export their own data” setting for your organization. If you don’t see the “Export data” button, ask an owner whether the setting is on.

The export includes your own chats and links to artifacts you own. If you leave the organization, you may not be able to open those links. The export doesn’t include the contents of files you uploaded, and it doesn't have a separate Claude Meetings (beta) folder yet.

Important: Primary Owners don’t see the “Export data” button in their personal settings. Instead, they export the whole organization’s data from Organization settings > Data and privacy. Learn more about exporting your organization’s data.


Artifacts in your export

Note: We’re removing artifacts’ saved data from exports. Until this change reaches you, your export may still include it.

Your export includes a list of artifacts with a link to each one. The list can also include details such as title, description, type, dates, view counts, and how many people each artifact is shared with.

Your export also includes your Claude profile, a list of the artifacts you added or asked to add to your profile or Explore, and the hearts you've given. Each heart shows when you gave it, plus the artifact's link if the artifact is still public.

The export doesn’t include artifacts’ text, files, saved data, comments, or earlier versions. It also doesn’t include files uploaded to artifacts. The list doesn’t include deleted artifacts or legacy artifacts (made in a chat before September 16, 2026). The text of a legacy artifact is usually in its chat.

To open a link, sign in with an active Claude account that has access to the artifact. A link won’t open if the artifact is no longer available. To keep your own copy, open the artifact, then export or download it, if that’s available. A download or export may not include the artifact’s saved data. Learn more about viewing and exporting artifacts.

A large export may split the list across several ZIP files. Unzip each file into its own folder, because the parts may overwrite each other.
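
If you have several ZIP files, a short script can give each one its own folder. This is a minimal sketch, assuming you saved all the ZIP files in one folder. The folder names and the function name are hypothetical.

```python
import zipfile
from pathlib import Path


def unzip_each(download_dir, output_dir):
    """Hypothetical helper: extract each ZIP file into a folder named after it."""
    created = []
    for archive in sorted(Path(download_dir).glob("*.zip")):
        # A separate folder per archive keeps same-named files from colliding.
        target = Path(output_dir) / archive.stem
        target.mkdir(parents=True, exist_ok=True)
        with zipfile.ZipFile(archive) as zip_file:
            zip_file.extractall(target)
        created.append(target)
    return created


if __name__ == "__main__":
    downloads = Path("downloads")  # Hypothetical folder holding the ZIP files.
    if downloads.is_dir():
        for folder in unzip_each(downloads, "claude-export"):  # Hypothetical name.
            print(f"Extracted to {folder}")
```

Each folder takes its name from its ZIP file, so two parts that contain a file with the same name end up in different folders instead of overwriting each other.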

Important: Save any artifacts you want to keep before you delete or close your account, because you can’t open the links afterward. The export we email you when your personal account closes doesn’t include copies of your artifacts. Even if it lists them as links, don’t rely on those links to open.


Can I import or migrate this data to another Claude account?

Exported data can't be imported into another personal Claude account, and we don't support migrating data between personal accounts.

If you're joining a Team or Enterprise organization, you can bring much of your work directly into the organization's workspace without an export, although not everything moves. This works only if you use the same email address for your personal account and your organization. For details, see “Move your personal Claude account to a Team or Enterprise organization”.
