Can you delete data that I sent via Team and Enterprise plans?

This article covers our commercial products, such as Claude for Work and the Anthropic API. For our consumer products, such as Claude Free, Pro, Max, and Ultra, including Claude Code when used with accounts on those plans, see here.

On Team and Enterprise plans, your prompts and conversations are retained so you can see your conversation history in the product. You can delete your chats to remove them from your visible history.

We also retain data in our backend systems as described here.

Read more here about deleting data sent via the API.

Enterprise plan customers can also set custom retention timelines for their organization’s data.
